# AI Contribution Policy
Source: https://modelcontextprotocol.io/community/ai-policy

How AI assistance must be disclosed in contributions to the MCP project, and which uses of AI are not allowed.

> [!WARNING]
>
> If you are using **any kind of AI assistance** to contribute to Model Context
> Protocol, it must be disclosed.

We welcome and encourage the use of AI tools to help improve Model Context Protocol. Many valuable contributions have benefited from AI assistance with code generation, bug fixes, and feature development.

That said, if you use any kind of AI assistance (e.g., agents such as Claude Code or Codex) while contributing to Model Context Protocol, **you must disclose it**, along with the extent to which you used it (e.g., documentation comments vs. code generation).

Trivial changes, like spacing or typo fixes, do not need disclosure.

An example disclosure:

> This PR was written primarily by Claude Code.

Or a more detailed disclosure:

> I consulted ChatGPT to understand the codebase but the solution was fully authored manually by myself.

Failing to disclose AI assistance disrespects the time of the people who review your contribution and makes it difficult for them to decide how much scrutiny to apply.

## What we're looking for

When submitting AI-assisted contributions, please ensure they include:

* **Clear disclosure of AI use** - You state that you used AI and to what degree you used it for the contribution
* **Human understanding** - You personally understand what the changes do
* **Clear rationale** - You can explain why the change is needed and how it fits the goals of Model Context Protocol
* **Concrete evidence** - Where applicable, you include test cases, scenarios, or examples that demonstrate the improvement
* **Your own analysis** - You tell us in your own words what you tested and what you are unsure about

## What we'll act on

We reserve the right to close any submission that appears not to follow the disclosure policy, or whose author does not clearly understand the changes they are proposing.

The following are prohibited, whether or not AI use is disclosed. They can result in a ban from the `modelcontextprotocol` organization and its community spaces, up to and including a permanent ban:

* **Opening overly verbose (not human-edited) AI-generated issues.** We treat them as spam.
* **Posting AI-generated messages in our contributor Discord server.** Some of our most productive human-to-human discussions happen in this space, and we have zero tolerance for AI-generated messages there.
* **Posting AI-generated comments or replies in public issues, pull requests, or discussions.** We're looking for good, high-signal feedback, not someone pointing their agent at a PR and asking for a response.
* **Posting AI-generated multimedia, including but not limited to images, audio, and videos.** This is simply not the right place for it.

This prohibition is about *taking part in conversations*: we all benefit from engaging with and learning from humans where it matters most, and we do not want AI used in direct human-to-human communication.

[Maintainers and trusted collaborators](/community/contributor-ladder) may use AI when contributing to MCP projects, as they have been vetted for both a deep understanding of the project and the domain expertise needed to steer AI agents in the right direction. The same disclosure policy applies to them.

Drive-by AI-generated comments will be deleted, and the people who post them banned.

## Scope

This policy applies to all repositories in the [modelcontextprotocol](https://github.com/modelcontextprotocol) organization, including the specification, SDKs, reference servers, and tooling.