# Antitrust Policy
Source: https://modelcontextprotocol.io/community/antitrust

MCP Project Antitrust Policy for participants and contributors

**Effective: September 29, 2025**

This policy applies to MCP meetings, working groups, interest groups, and any other project forum where competitors may be present. See [Meetings and channels](/community/working-interest-groups#meetings-and-channels) for how group meetings are run.

## Introduction

The goal of the Model Context Protocol open source project (the "Project") is to develop a universal standard for model-to-world interactions, including enabling LLMs and agents to seamlessly connect with and utilize external data sources and tools. The purpose of this Antitrust Policy (the "Policy") is to avoid antitrust risks in carrying out this pro-competitive mission.

Participants in and contributors to the Project (collectively, "participants") will use their best reasonable efforts to comply in all respects with all applicable state and federal antitrust and trade regulation laws, and applicable antitrust/competition laws of other countries (collectively, the "Antitrust Laws").

The goal of Antitrust Laws is to encourage vigorous competition. Nothing in this Policy prohibits or limits the ability of participants to make, sell or use any product, or otherwise to compete in the marketplace. This Policy provides general guidance on compliance with Antitrust Law. Participants should contact their respective legal counsel to address specific questions.

This Policy is conservative and is intended to promote compliance with the Antitrust Laws, not to create duties or obligations beyond what the Antitrust Laws actually require. In the event of any inconsistency between this Policy and the Antitrust Laws, the Antitrust Laws preempt and control.

## Participation

Technical participation in the Project shall be open to all, subject only to compliance with the provisions of the Project's charter and other governance documents.

## Conduct of Meetings

At meetings among actual or potential competitors, there is a risk that participants in those meetings may improperly disclose or discuss information in violation of the Antitrust Laws or otherwise act in an anti-competitive manner. To avoid this risk, participants must adhere to the following policies when participating in Project-related or sponsored meetings, conference calls, or other forums (collectively, "Project Meetings").

Participants must not, in fact or appearance, discuss or exchange information regarding:

* An individual company's current or projected prices, price changes, price differentials, markups, discounts, allowances, terms and conditions of sale, including credit terms, etc., or data that bear on prices, including profits, margins or cost.
* Industry-wide pricing policies, price levels, price changes, differentials, or the like.
* Actual or projected changes in industry production, capacity or inventories.
* Matters relating to bids or intentions to bid for particular products, procedures for responding to bid invitations, or specific contractual arrangements.
* Plans of individual companies concerning the design, characteristics, production, distribution, marketing or introduction dates of particular products, including proposed territories or customers.
* Matters relating to actual or potential individual suppliers that might have the effect of excluding them from any market or of influencing the business conduct of firms toward such suppliers.
* Matters relating to actual or potential customers that might have the effect of influencing the business conduct of firms toward such customers.
* Individual company current or projected cost of procurement, development or manufacture of any product.
* Individual company market shares for any product or for all products.
* Confidential or otherwise sensitive business plans or strategy.

In connection with all Project Meetings, participants must do the following:

* Adhere to prepared agendas.
* Insist that meeting minutes be prepared and distributed to all participants, and that meeting minutes accurately reflect the matters that transpired.
* Consult with their respective counsel on all antitrust questions related to Project Meetings.
* Protest against any discussions that appear to violate these policies or the Antitrust Laws, leave any meeting in which such discussions continue, and insist that such protest be noted in the minutes.

## Requirements/Standard Setting

The Project may establish standards, technical requirements and/or specifications for use (collectively, "requirements"). Participants shall not enter into agreements that prohibit or restrict any participant from establishing or adopting any other requirements. Participants shall not undertake any efforts, directly or indirectly, to prevent any firm from manufacturing, selling, or supplying any product not conforming to a requirement.

The Project shall not promote standardization of commercial terms, such as terms for license and sale.

## Contact Information

To contact the Project regarding matters addressed by this Antitrust Policy, please send an email to [antitrust@modelcontextprotocol.io](mailto:antitrust@modelcontextprotocol.io), and reference "Antitrust Policy" in the subject line.