# Group Charter Template
Source: https://modelcontextprotocol.io/community/charter-template

How to submit a charter for an MCP working group or interest group, with a link to the template.

This page links to the charter template that every working group and interest group must follow, and explains how to submit a charter. The template was adopted by [SEP-2149](/seps/2149), a Specification Enhancement Proposal (SEP). Both the template and the rules in [Working Groups and Interest Groups](/community/working-interest-groups) are changed by a Process SEP.

Each charter lives at `docs/community/working-groups/<name>.mdx` or `docs/community/interest-groups/<name>.mdx` in the [modelcontextprotocol repository](https://github.com/modelcontextprotocol/modelcontextprotocol). A charter records only the group's mission, scope, leadership, membership and operations; it does not restate the rules that apply to every group. Template sections marked **(WG only)** are required for working groups and optional for interest groups. To start a group, see [Forming a group](/community/working-interest-groups#forming-a-group).
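
The charter location depends only on the group type and name. The following is a minimal sketch of that mapping. The two directories come from the paths above. The `charter_path` helper and the `"wg"` and `"ig"` keys are hypothetical, and it assumes that `<name>` matches the last segment of the group's page URL (for example, `transports`).

```python
from pathlib import PurePosixPath

# Directories come from the charter paths above.
# The "wg" and "ig" keys are hypothetical labels for this sketch.
CHARTER_DIRS = {
    "wg": PurePosixPath("docs/community/working-groups"),
    "ig": PurePosixPath("docs/community/interest-groups"),
}


def charter_path(group_type: str, name: str) -> PurePosixPath:
    """Hypothetical helper: return a charter path relative to the repository root."""
    if group_type not in CHARTER_DIRS:
        raise ValueError(f"unknown group type: {group_type!r}")
    # Assumption: `name` matches the last segment of the group's page URL.
    return CHARTER_DIRS[group_type] / f"{name}.mdx"


print(charter_path("wg", "transports"))
# docs/community/working-groups/transports.mdx
print(charter_path("ig", "security"))
# docs/community/interest-groups/security.mdx
```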

## Submitting a charter

* The group must already be sponsored under [Forming a group](/community/working-interest-groups#forming-a-group).
* Copy [`.github/CHARTER_TEMPLATE.mdx`](https://github.com/modelcontextprotocol/modelcontextprotocol/blob/main/.github/CHARTER_TEMPLATE.mdx) into the charter file and replace the placeholders. Delete the `{/* */}` guidance comments or leave them exactly as written. Do not convert them to HTML comments, which break the MDX build, and do not wrap them, because `npm run format` corrupts a `{/* */}` comment that spans lines.
* Run `npm run prep`, then push.
* Open a pull request that adds the charter file, a navigation entry under Working Groups or Interest Groups in `docs/docs.json`, and a line under [Current groups](/community/working-interest-groups#current-groups).
* A Core Maintainer reviews the pull request under the requirements in [Amending or retiring a group](/community/working-interest-groups#amending-or-retiring-a-group).
* Later changes to the charter follow [Amending or retiring a group](/community/working-interest-groups#amending-or-retiring-a-group) and add a row to its Changelog.
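
The two comment pitfalls in the steps above can be caught before running `npm run prep`. The following is a minimal sketch of such a check, not a tool from the repository. The `comment_problems` helper, its messages and the sample text are hypothetical, and it assumes the charter has no code blocks containing comment syntax, since it does not parse MDX.

```python
import re


def comment_problems(text: str) -> list[str]:
    """Hypothetical helper: report comments that would break the build or the formatter.

    Assumption: the text has no code blocks containing comment syntax.
    This is a plain text scan, not an MDX parser.
    """

    def line_of(offset: int) -> int:
        # 1-indexed line number of a character offset.
        return text.count("\n", 0, offset) + 1

    problems = []
    # Any HTML comment breaks the MDX build.
    for match in re.finditer(r"<!--", text):
        problems.append(f"line {line_of(match.start())}: HTML comment")
    # DOTALL lets a match cross lines; the lazy .*? stops at the first closing */}.
    for match in re.finditer(r"\{/\*.*?\*/\}", text, flags=re.DOTALL):
        if "\n" in match.group():
            problems.append(f"line {line_of(match.start())}: multi-line MDX comment")
    return problems


# Hypothetical sample: one valid comment followed by two problem comments.
sample = "# Charter\n{/* fine */}\n<!-- breaks -->\n{/* spans\nlines */}\n"
for problem in comment_problems(sample):
    print(problem)
# line 3: HTML comment
# line 4: multi-line MDX comment
```

An empty result means only that neither pattern was found; it does not replace `npm run prep`.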

> [!NOTE]
>
> [Transports](/community/working-groups/transports) and
> [Security](/community/interest-groups/security) are filled-in examples for a
> working group and an interest group, respectively.