# Communication
Source: https://modelcontextprotocol.io/community/communication

The MCP project's communication channels, when a channel may be private, and where decisions are recorded.

This page was adopted by [SEP-994](/seps/994), a Specification Enhancement Proposal (SEP), and changes to it go through a Process SEP. The [Code of Conduct](https://github.com/modelcontextprotocol/modelcontextprotocol/blob/main/CODE_OF_CONDUCT.md) governs every channel. If you are new to the project, start at [Contributing](/community/contributing).

## Channels

| Channel | Use it for |
| - | - |
| [Discord](https://discord.gg/modelcontextprotocol) | Real-time coordination among contributors, including working group, interest group and SDK discussion |
| [Meeting calendar](https://meet.modelcontextprotocol.io/) | Open group and maintainer meetings. For how meetings run, see [Meetings and channels](/community/working-interest-groups#meetings-and-channels) |
| [GitHub Discussions](https://github.com/modelcontextprotocol/modelcontextprotocol/discussions) | Announcements, and meeting agendas and notes (in the Meeting Notes categories). Only people with write access to the `modelcontextprotocol/modelcontextprotocol` repository can open a discussion. Ideas, feature requests and questions start on Discord |
| [GitHub Issues](https://github.com/modelcontextprotocol/modelcontextprotocol/issues) | Reproducible bugs, scoped documentation tasks, and CI and release tasks, filed through the issue forms. [SEPs](/community/sep-guidelines) are pull requests to `seps/`, not issues |
| [Security advisories](/community/policies#reporting-a-vulnerability) | Vulnerabilities. Never post one in a public channel |

Each SDK and project repository has its own issue tracker and Discord channel. Most of these repositories have Discussions turned off and use Issues instead; `modelcontextprotocol/modelcontextprotocol` and the registry are the main exceptions. Vulnerability reports follow the [Security Policy](/community/policies#reporting-a-vulnerability).
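
The table above amounts to a routing rule from the kind of item to the place it starts. A minimal sketch of that rule follows; the item labels and the `route` helper are hypothetical names for illustration, not project tooling.

```python
# Hypothetical labels; the destinations come from the Channels table.
ROUTES = {
    "idea": "Discord",
    "feature request": "Discord",
    "question": "Discord",
    "announcement": "GitHub Discussions",
    "meeting notes": "GitHub Discussions",
    "reproducible bug": "GitHub Issues",
    "documentation task": "GitHub Issues",
    "ci task": "GitHub Issues",
    "release task": "GitHub Issues",
    "sep": "pull request to seps/",
    "vulnerability": "security advisory",
}


def route(kind: str) -> str:
    """Hypothetical helper: return where an item of this kind starts."""
    key = kind.strip().lower()
    if key not in ROUTES:
        # No default destination: an unrecognized item raises instead.
        raise ValueError(f"no route for {kind!r}")
    return ROUTES[key]


print(route("SEP"))            # pull request to seps/
print(route("vulnerability"))  # security advisory
```

The sketch raises an error on an unknown kind rather than falling back to Discord, so a mislabeled vulnerability report is never sent to a public channel by default.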

## Discord

The [MCP Contributor Discord](https://discord.gg/modelcontextprotocol) is for people working on the protocol and its projects, and is where discussion of the protocol and its design starts. It is not a support channel: report a reproducible bug as an issue on the repository it affects, and start from the documentation for questions about using MCP. Do not market products or services on the server, and mention vendors only as examples relevant to the specification.

Channels are named `#general` for project-wide discussion, `#<name>-wg` and `#<name>-ig` for each working group and interest group, and `#<lang>-sdk-dev` for each SDK. Other projects have a channel such as `#inspector-dev`. Propose a new group in `#wg-ig-group-creation`. Responses are best-effort.
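
The naming convention can be read as a small set of patterns. In the sketch below, the `classify_channel` helper and the `#example-*` names are hypothetical.

```python
import re

# Stands for the <name> or <lang> part of a channel name.
NAME = r".+"

# Checked in order; the first full match wins.
PATTERNS = [
    ("project-wide", re.compile(r"#general")),
    ("group proposals", re.compile(r"#wg-ig-group-creation")),
    ("working group", re.compile(rf"#{NAME}-wg")),
    ("interest group", re.compile(rf"#{NAME}-ig")),
    ("SDK", re.compile(rf"#{NAME}-sdk-dev")),
    ("other project", re.compile(r"#inspector-dev")),
]


def classify_channel(channel: str) -> str:
    """Hypothetical helper: return the kind of channel a name denotes."""
    for kind, pattern in PATTERNS:
        if pattern.fullmatch(channel):
            return kind
    return "unknown"


print(classify_channel("#example-wg"))       # working group (hypothetical name)
print(classify_channel("#example-sdk-dev"))  # SDK (hypothetical name)
print(classify_channel("#inspector-dev"))    # other project
```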

Channels are public by default. Private channels are restricted to designated maintainers and Community Moderators. They exist only for security incidents (CVEs and protocol vulnerabilities), people and Code of Conduct matters, and coordination that needs an immediate or focused response from a limited audience. A private channel is a temporary incident room, not a place for routine development, although matters concerning an individual contributor may remain private. Some maintainer decision channels are read-only.

## Decision records

Discord is not the record. A Discord discussion heading toward a technical or governance decision must move to a GitHub Discussion. Every technical or governance decision, including a Core Maintainer outcome on a SEP, is written up in a Discussion with the `notes` label, or on the SEP's pull request. Specification changes are also recorded in the [changelog](/specification/draft/changelog), and process changes in these community pages.

A record names who decided, the context, the options considered, the rationale, and the next steps. For meeting agendas and notes, see [Meetings and channels](/community/working-interest-groups#meetings-and-channels).
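
The five parts of a record can serve as a checklist before posting. The following is a minimal sketch, assuming a Markdown write-up; the `DecisionRecord` class, its field names, the section headings and the sample values are hypothetical, not a template the project prescribes.

```python
from dataclasses import dataclass, fields


@dataclass
class DecisionRecord:
    """Hypothetical model of the five parts a record names."""

    decided_by: list[str]
    context: str
    options: list[str]
    rationale: str
    next_steps: list[str]

    def missing(self) -> list[str]:
        """Return the names of fields left empty."""
        return [f.name for f in fields(self) if not getattr(self, f.name)]

    def to_markdown(self) -> str:
        """Render the record as Markdown, refusing incomplete drafts."""
        gaps = self.missing()
        if gaps:
            raise ValueError(f"incomplete record: {', '.join(gaps)}")
        # Assumption: these headings are illustrative only.
        sections = [
            ("Decided by", ", ".join(self.decided_by)),
            ("Context", self.context),
            ("Options considered", "\n".join(f"- {o}" for o in self.options)),
            ("Rationale", self.rationale),
            ("Next steps", "\n".join(f"- {s}" for s in self.next_steps)),
        ]
        return "\n\n".join(f"## {title}\n\n{body}" for title, body in sections)


# Placeholder values for illustration only.
draft = DecisionRecord(
    decided_by=["Maintainer A", "Maintainer B"],
    context="Summary of the Discord thread.",
    options=["Option 1", "Option 2"],
    rationale="",
    next_steps=["Open a pull request"],
)
print(draft.missing())  # ['rationale']

draft.rationale = "Why Option 1 was chosen."
print(draft.to_markdown())
```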