# Contributing to MCP
Source: https://modelcontextprotocol.io/community/contributing

How to contribute to the Model Context Protocol specification, docs and SDKs.

MCP is an open source project that welcomes contributions from the community. You don't need a change ready to get involved.

You'll find the specification, these docs and Specification Enhancement Proposals (SEPs) in the [specification repository](https://github.com/modelcontextprotocol/modelcontextprotocol). Each SDK and tool has its own repository in the [`modelcontextprotocol`](https://github.com/modelcontextprotocol) organization.

To build with MCP, start with the [server](/docs/develop/build-server) and [client](/docs/develop/build-client) guides, the [SDK list](/docs/sdk) or the [MCP Registry](/registry/about).

To join the discussions, start with the [working groups and interest groups](/community/working-interest-groups) that organize the protocol work. Their meetings are open to anyone and are listed on [meet.modelcontextprotocol.io](https://meet.modelcontextprotocol.io/). [Meetings and channels](/community/working-interest-groups#meetings-and-channels) sets out how a meeting is announced and minuted. You don't need an invitation or a role to attend or speak at a meeting, comment on a pull request or open an issue.

The same working groups and interest groups are also on Discord.

## Where to start

**1. Join Discord**

Contributors talk about the protocol on [Discord](/community/communication#discord).

**2. Find your group**

Pick the [working group](/community/working-interest-groups#current-groups) or Discord channel that covers your area. If none fits, use `#general`.

To find work in the specification repository, read its [open issues](https://github.com/modelcontextprotocol/modelcontextprotocol/issues) or ask in the group's channel what needs doing.

**3. Talk to the lead**

Each group's page names its leads. Post what you want to work on in the group's channel.

Anyone can join a group meeting, comment on a pull request or open an issue. Before you attend a meeting, check the [calendar](https://meet.modelcontextprotocol.io/) and read the [Antitrust Policy](/community/antitrust).

The sections below cover each kind of change.

## Report a problem

[Report a vulnerability](/community/policies#reporting-a-vulnerability) in private.

For a bug, typo or unclear text in the specification or these docs, open an [issue](https://github.com/modelcontextprotocol/modelcontextprotocol/issues/new/choose). For an SDK or tool, open it in that repository.

Please don't post usage questions in the repositories. We stopped taking them there because of spam.

## Change the specification or docs

Only members of the `modelcontextprotocol` GitHub organization can open pull requests on the specification repository. Membership comes from being active on issues or in working groups and interest groups. The [Member](/community/contributor-ladder#member) role on the contributor ladder lists the requirements and who sponsors a new member.

Members follow [CONTRIBUTING.md](https://github.com/modelcontextprotocol/modelcontextprotocol/blob/main/CONTRIBUTING.md#submitting-changes). Everyone else uses the steps below. For a small fix such as a typo, a broken link or a minor specification bug, the first step is enough.

**1. Raise the change**

For a bug or other small fix, open an issue with the [Report a bug](https://github.com/modelcontextprotocol/modelcontextprotocol/issues/new?template=bug_report.yml) form and describe the fix. Raise any other change in the relevant working group's channel or `#general`. A member or maintainer can pick it up from there.

**2. Push a branch**

To supply the change itself, push to a fork, or to a working group repository you can write to. Fixes to the specification go in `docs/specification/draft/` and fixes to the versioned guides in `docs/docs/draft/`. The dated folders hold released versions. Keep each change to one concern. [CONTRIBUTING.md](https://github.com/modelcontextprotocol/modelcontextprotocol/blob/main/CONTRIBUTING.md) covers setup and checks.

**3. Ask for a pull request**

Link the branch in that issue or channel and ask a member or maintainer to open a pull request that credits you.

A change to the protocol itself needs a [SEP](#propose-a-protocol-change).
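Steps 2 and 3 can be partly scripted. This is a minimal sketch, not a project tool: it flags changed files that sit in a released folder instead of `draft/`, and builds a GitHub compare link you can post in the issue or channel. It assumes the dated folders are named `YYYY-MM-DD`, that your branch lives in a fork of the specification repository, and that the target branch is `main`. The names `released_paths` and `compare_url` are hypothetical.

```python
import re
import sys
from urllib.parse import quote

REPO = "modelcontextprotocol/modelcontextprotocol"

# Assumption: released versions live in folders named YYYY-MM-DD.
RELEASED = re.compile(r"^docs/(specification|docs)/\d{4}-\d{2}-\d{2}/")


def released_paths(changed: list[str]) -> list[str]:
    """Hypothetical helper: return the changed paths inside a dated folder."""
    return [path for path in changed if RELEASED.match(path)]


def compare_url(user: str, branch: str, base: str = "main") -> str:
    """Hypothetical helper: link comparing a fork's branch with the base branch."""
    # Assumption: the branch is in a fork, so GitHub accepts the user:branch form.
    return f"https://github.com/{REPO}/compare/{base}...{user}:{quote(branch)}"


if __name__ == "__main__":
    # Treat each command-line argument as a repository-relative path.
    for path in released_paths(sys.argv[1:]):
        print(f"released version, move the fix to draft/: {path}")
```

If you save it as `check_paths.py` (a hypothetical name), you can pass it your changed files with `python check_paths.py $(git diff --name-only main...HEAD)`. It does not replace the checks in CONTRIBUTING.md.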

## Work on an SDK or tool

Inspector and the reference servers accept issues only, not pull requests.

**1. Read the contributing guide**

Each repository sets its own rules, and some close pull requests that have no assigned issue. If a repository has no guide, ask in its channel, such as `#python-sdk-dev`.

**2. Pick an issue**

Look for [`good first issue`](https://github.com/search?q=org%3Amodelcontextprotocol+is%3Aissue+is%3Aopen+label%3A%22good+first+issue%22&type=issues) or `help wanted`, or open a new one. Ask to be assigned if the guide requires it.

**3. Open a pull request**

For anything larger than a small bug fix, agree on the approach in the issue before you write code.

The [SDK list](/docs/sdk) shows each SDK's [tier](/community/sdk-tiers), which sets its issue triage times.
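The `good first issue` link in step 2 is an ordinary GitHub search, so the same query works for `help wanted` or for a single repository. This is a minimal sketch that builds such links. The helper `issue_search_url` and its parameters are hypothetical, and it assumes each repository uses these exact label names.

```python
from typing import Optional
from urllib.parse import urlencode

ORG = "modelcontextprotocol"


def issue_search_url(
    label: str, repo: Optional[str] = None, unassigned: bool = False
) -> str:
    """Hypothetical helper: GitHub search URL for open issues with a label."""
    # Search one repository if given, otherwise the whole organization.
    scope = f"repo:{ORG}/{repo}" if repo else f"org:{ORG}"
    # Quote the label so multi-word names are matched as one label.
    terms = [scope, "is:issue", "is:open", f'label:"{label}"']
    if unassigned:
        # Hide issues that already have an assignee.
        terms.append("no:assignee")
    query = urlencode({"q": " ".join(terms), "type": "issues"})
    return f"https://github.com/search?{query}"


if __name__ == "__main__":
    print(issue_search_url("good first issue"))
    # Assumption: python-sdk uses the "help wanted" label.
    print(issue_search_url("help wanted", repo="python-sdk", unassigned=True))
```

Filtering on `no:assignee` helps in repositories that require assignment, because it skips issues someone else has already been given.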

## Propose a protocol change

Protocol changes go through a [SEP](/community/sep-guidelines). Bug fixes and clarifications [do not need one](/community/sep-guidelines#when-you-need-a-sep).

A SEP needs a [sponsor](/community/sep-guidelines#sponsors): a working group or the Core Maintainers.

**1. Check the roadmap**

See whether the idea fits the current focus on the [roadmap](/development/roadmap). SEPs within its priority areas get [expedited review](/development/roadmap#sep-prioritization).

**2. Bring it to a working group**

Raise the idea with the [working group](/community/working-interest-groups#current-groups) that covers the area, in its channel or at a meeting. If the area belongs to an interest group, that group can start a working group through the [forming a group](/community/working-interest-groups#forming-a-group) process, and the new working group sponsors the SEP. The SEP pull request [must link to the group discussion](/community/sep-guidelines#workflow).

**3. Draft a SEP the group sponsors**

Once the group reaches consensus, write a SEP that the group is willing to [sponsor](/community/sep-guidelines#sponsors). Until a group agrees to sponsor it, keep work in progress in a draft pull request. Include a prototype that meets the [Prototype Requirements](/community/sep-guidelines#prototype-requirements), and consider shipping the idea as an [extension](/extensions/overview) if it fits that model.

**4. Bring it to the Core Maintainers**

Follow the [workflow](/community/sep-guidelines#workflow). By this point you should be a member of the working group and have permission to open pull requests on the specification repository (see [Member](/community/contributor-ladder#member)). If you do not have that permission yet, the working group's leads open the pull request. The SEP's sponsor brings it to the Core Maintainers for review.

## Other ways to help

* Review open SEPs and draft specification pull requests.
* Reproduce reported bugs.
* Test SDK release candidates against the draft specification.
* Write [conformance](https://github.com/modelcontextprotocol/conformance) scenarios. A Standards Track SEP with observable protocol behavior [needs a scenario](/community/sep-guidelines#conformance-test-requirement) to reach Final.

## Growing your role

To take on a bigger role, see the [Contributor Ladder](/community/contributor-ladder). [Governance](/community/governance) covers who decides what, and [MAINTAINERS.md](https://github.com/modelcontextprotocol/modelcontextprotocol/blob/main/MAINTAINERS.md) lists the current maintainers.

## Ground rules

* The [Code of Conduct](/community/policies#code-of-conduct) applies in every repository, channel and meeting.
* [Disclose](/community/ai-policy) any AI assistance.
* AI agents must follow [AGENTS.md](https://github.com/modelcontextprotocol/modelcontextprotocol/blob/main/AGENTS.md), which limits when they can open issues and pull requests.
* Contributions are [licensed](/community/policies#licensing-and-intellectual-property) under Apache-2.0 for code and specifications, and under CC-BY-4.0 for other documentation.