# Contributor Ladder
Source: https://modelcontextprotocol.io/community/contributor-ladder

This page defines the contributor roles in the MCP project, what each requires and grants, and how people move between them. It was adopted by [SEP-2148](/seps/2148), a Specification Enhancement Proposal (SEP), and is changed by a Process SEP. Authority between roles is defined in [Governance](/community/governance#roles), and the group-level roles (WG Member, WG Lead, IG Facilitator) in [Working Groups and Interest Groups](/community/working-interest-groups).

## Roles at a glance

| Role | What it is | Access granted | Minimum time |
| - | - | - | - |
| [Contributor](#contributor) | Anyone who has contributed to MCP in any form | None. Issues and group meetings are open to all. [Pull requests](/community/contributing#change-the-specification-or-docs) vary by repository | None |
| [Member](#member) | Established, active contributor | GitHub organization membership, triage rights | 2-3 months of active participation |
| [Maintainer](#maintainer) | Steward of a named area (an SDK, a tool, a docs area, a group) | Merge rights in the area, listed in [`MAINTAINERS.md`](https://github.com/modelcontextprotocol/modelcontextprotocol/blob/main/MAINTAINERS.md) | 6 months as Member |
| [Core Maintainer](#core-maintainer) | Project-wide technical leadership. Authority in [Governance](/community/governance#roles) | Administrative rights on all repositories | By invitation after sustained Maintainer contribution |
| [Lead Maintainer](#lead-maintainer) | Founding role. Authority in [Governance](/community/governance#roles) | Administrative rights on all repositories and infrastructure | Founders and their successors only |
| [Community Moderator](#community-moderator) | Code of Conduct enforcement and incident handling | Moderation tools on Discord and GitHub Discussions | Member status, parallel track |

Timelines are minimums, advancement is discretionary, and an exception requires Core Maintainer approval with written rationale. Code, specification text, documentation, triage, security work, community work and moderation all count equally toward every role.

## Contributor

A Contributor is anyone who has contributed to MCP in any form: issues, pull requests, group discussion, documentation, or help to others. There are no formal requirements. Start at [Contributing](/community/contributing#where-to-start) and join the channels listed in [Communication](/community/communication). Pull requests on the specification repository are opened by [Members](#member). Other repositories set their own rules in their contributing guides.

## Member

**Requirements.** Several contributions to MCP, including at least one merged pull request or accepted contribution. Ongoing engagement over 2-3 months rather than one-off contributions. Two-factor authentication enabled on GitHub. No objection from existing Members within 7 days of nomination.

**Sponsorship and approval.** Sponsored by two Members or Maintainers from different organizations, or by one Core Maintainer or Lead Maintainer. Approved when no existing Member objects within 7 days of nomination.

**Duties.** Respond to issues and pull requests assigned to you. Help onboard new contributors when you can. Follow the [Code of Conduct](https://github.com/modelcontextprotocol/modelcontextprotocol/blob/main/CODE_OF_CONDUCT.md).

**Privileges.** GitHub organization membership with triage rights. Can be assigned issues and pull requests and use review commands such as `/lgtm`. Can open pull requests on the specification repository, as set out in [Contributing](/community/contributing#change-the-specification-or-docs). Eligible to serve as WG Lead or IG Facilitator. The member lists in the [access repository](https://github.com/modelcontextprotocol/access) are the roster. No separate list is published.

**Minimum time.** 2-3 months of active participation.

## Maintainer

**Requirements.** Six or more months as a Member with sustained contributions. Leadership or ownership of something concrete: an SDK, a tool, a documentation area, a working or interest group, or a significant initiative. Putting the project's interests ahead of any employer's. Knowledge of the [roadmap](/development/roadmap), the [design principles](/community/design-principles) and how the area is used in practice. Completed security and governance onboarding.

**Sponsorship and approval.** Sponsored by one Maintainer or Core Maintainer. Approved by Core Maintainers.

**Duties.**

* Own the operational health of the area, including test stability, documentation currency, the release process and milestone planning.
* Review escalated decisions within the timelines under [Escalation](#escalation), and make sure proposals that reach Core Maintainers are refined and account for ecosystem-wide impact.
* Mentor Members and sponsor future Maintainers.
* Speak for the area's users, represent MCP externally when asked, and take part in roadmap and governance discussions and in the project's GitHub and Discord channels.

**Privileges.** Merge rights in owned areas. May sponsor Members, Maintainers and SEPs (see [SEP Guidelines](/community/sep-guidelines#sponsors)). Included in roadmap and prioritization discussions. Listed in [`MAINTAINERS.md`](https://github.com/modelcontextprotocol/modelcontextprotocol/blob/main/MAINTAINERS.md).

**Minimum time.** 6 months as Member.

### Release managers

Primary and secondary release managers are selected from the project's [Maintainers](#maintainer).

Maintainers can nominate themselves for these roles. A candidate is selected when more than half of the [Core Maintainers](#core-maintainer) vote in favor. The voting group includes Lead Maintainers but not emeritus members.

If a release manager becomes unavailable, Core Maintainers can select a replacement through the same nomination and voting process.
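
The selection threshold can be illustrated with a minimal sketch. The `Voter` type, the role strings and the function name are hypothetical, and the sketch assumes that "more than half" is measured against the whole voting group rather than only the votes cast.

```python
from dataclasses import dataclass


@dataclass(frozen=True)
class Voter:
    """Hypothetical record of one person's standing and vote."""

    role: str  # for example "maintainer", "core" or "lead"
    in_favor: bool  # False covers a vote against, an abstention or no vote
    emeritus: bool = False


def release_manager_selected(voters: list[Voter]) -> bool:
    """Return True when more than half of the voting group is in favor."""
    # The voting group is Core and Lead Maintainers who are not emeritus.
    group = [v for v in voters if v.role in {"core", "lead"} and not v.emeritus]
    yes = sum(v.in_favor for v in group)
    # Assumption: the denominator is the whole group, so an exact tie fails.
    return 2 * yes > len(group)
```

Under this reading, a group of six needs four votes in favor, and three is not enough.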

The secondary release manager becomes the primary release manager for the following release. Core Maintainers select a new secondary release manager before planning for that release begins. The primary release managers for the first release do not need to have served as secondary release managers.

The primary release manager coordinates:

* The release calendar
* SEP review scheduling
* Soft and hard freezes
* SDK readiness
* Release publication
* Release communications

The secondary release manager helps maintain the [SEP review queue](/community/release-cycle#sep-review-queue) and handoff notes while preparing to lead the next release cycle.

Release cycles overlap by two months. During the overlap, the secondary release manager is also the primary release manager for the following cycle and leads its planning with the new secondary release manager.
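
The handoff between cycles can be sketched as a sliding pair over the people selected, in order of selection. The function and the names are hypothetical, and the sketch assumes one primary and one secondary per release with no mid-cycle replacements.

```python
def release_pairs(selected: list[str]) -> list[tuple[str, str]]:
    """Return a (primary, secondary) pair for each consecutive release.

    Assumption: selected[0] is the first primary, and every later entry is
    a newly selected secondary, listed in the order of selection.
    """
    # Each secondary appears again as the primary of the following release.
    return list(zip(selected, selected[1:]))


# Hypothetical names, for illustration only.
print(release_pairs(["ana", "ben", "chi"]))  # [('ana', 'ben'), ('ben', 'chi')]
```

In this example, `ben` is secondary for the first release and primary for the second, and holds both roles during the two-month overlap.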

The outgoing primary release manager remains accountable for the current release until it is published. On release day, the release managers complete the handoff notes with outstanding issues and their owners.

After each release, the release managers publish a retrospective. It covers SEP review queue wait times, readiness at soft freeze, SDK beta availability, critical fixes after hard freeze, and release manager workload while cycles overlap.

A release manager who is blocked can escalate the decision to the Core Maintainers.

Core Maintainers accept or reject SEPs and approve any change after hard freeze. They also make sure that release managers have the access and resources they need, and invite them to Core Maintainer meetings.

The [release cycle](/community/release-cycle) defines the schedule and deadlines, and the [maintainer roster](https://github.com/modelcontextprotocol/modelcontextprotocol/blob/main/MAINTAINERS.md#release-managers) lists the current release managers.

## Core Maintainer

**Requirements.** Six or more months as a Maintainer or in equivalent standing. Demonstrated judgment on project-wide decisions. Trusted across organizations.

**Sponsorship and approval.** Nominated by a majority of Core Maintainers and approved by Lead Maintainers, or appointed directly by Lead Maintainers. Removal is by Lead Maintainers (see [Governance](/community/governance#roles)).

**Duties.** Steward the design principles and the roadmap, and exercise long-term restraint in evolving the protocol. Decide contested and cross-cutting technical questions and governance matters under the [decision process](/community/governance#decision-process). Represent the project externally, plan succession, and watch community health. Attend the Core Maintainer meeting every two weeks and [Steering Group](/community/governance#roles) meetups.

**Privileges.** Vote on SEPs and governance matters. Approve Maintainers, breaking changes and major specification revisions. Administrative rights on all MCP repositories. Listed in [`MAINTAINERS.md`](https://github.com/modelcontextprotocol/modelcontextprotocol/blob/main/MAINTAINERS.md).

**Minimum time.** By invitation after sustained Maintainer contribution.

The Core Maintainer group is kept small and delegates to Maintainers, WG Leads and IG Facilitators rather than growing. When evaluating candidates, Core Maintainers consider whether the group reflects the breadth of MCP adoption, including enterprise adopters running MCP in production.

## Lead Maintainer

Lead Maintainer is the founding role, held for life, with no advancement path into it. A Lead Maintainer holds every Core Maintainer duty and privilege plus the powers listed in [Governance](/community/governance#roles) (veto, appointment and removal of Core Maintainers, acting alone).

### Succession

If a Lead Maintainer leaves the role for any reason, succession begins on their written notice or, if they cannot give notice, when the remaining Lead Maintainers or the Core Maintainers determine that the Lead Maintainer is unable to continue serving.

If one or more Lead Maintainers remain, they appoint the successor (by majority vote if more than one remains) and continue to govern until the successor is appointed. If no Lead Maintainers remain, the Core Maintainers appoint a successor by majority vote within 30 days. Until a new Lead Maintainer is appointed, the project operates by two-thirds vote of Core Maintainers.

## Community Moderator

**Requirements.** Member status. Composure and good judgment in community interactions. Working knowledge of the [Code of Conduct](https://github.com/modelcontextprotocol/modelcontextprotocol/blob/main/CODE_OF_CONDUCT.md). Discretion and fairness in sensitive situations.

**Sponsorship and approval.** Sponsored and approved by one Core Maintainer or Lead Maintainer. Core Maintainers may remove a moderator for failure to uphold moderation standards or for Code of Conduct violations. A moderator may step down at any time.

**Duties.**

* Watch community channels, including Discord and GitHub Discussions, for Code of Conduct violations.
* Triage and respond to Code of Conduct reports, and escalate serious or complex incidents to Core Maintainers.
* Coordinate with other moderators so that enforcement is consistent.
* Record moderation actions and keep incident details confidential.
* Recuse from any incident you are party to. Those incidents go directly to Core Maintainers.

**Privileges.** Moderation rights and tools on Discord and GitHub Discussions, and access to private moderator channels. May warn, mute or temporarily ban users for Code of Conduct violations. Listed in [`MAINTAINERS.md`](https://github.com/modelcontextprotocol/modelcontextprotocol/blob/main/MAINTAINERS.md#community-moderators).

**Minimum time.** None beyond Member status.

Community Moderator is a parallel track that may be held alongside any other role and is not a prerequisite for technical advancement. Moderation work counts toward every role.

## Leading a working or interest group

WG Lead and IG Facilitator require Member status, not Maintainer status, and the work counts toward advancement to Maintainer. Their requirements, sponsorship and duties are defined in [Working Groups and Interest Groups](/community/working-interest-groups#leadership).

## Advancement process

You may nominate yourself or be nominated by a sponsor. Self-nominees still need the sponsors listed below.

1. The nominee or a sponsor opens an issue in the [specification repository](https://github.com/modelcontextprotocol/modelcontextprotocol) using the nomination template, with links to the contributions that meet the role's requirements.
2. Sponsors confirm their support in the thread.
3. A 7-day community comment period runs.
4. The approving body decides and records the outcome in the thread.
5. Access is provisioned through the [access repository](https://github.com/modelcontextprotocol/access) and the new role-holder completes onboarding.

| Role | Sponsors | Approved by |
| - | - | - |
| Member | 2 Members or Maintainers from different organizations, or 1 Core or Lead Maintainer | No objection from existing Members within 7 days |
| Maintainer | 1 Maintainer or Core Maintainer | Core Maintainers |
| Core Maintainer | Nominated by a majority of Core Maintainers | Lead Maintainers, who may instead appoint directly |
| Community Moderator | 1 Core or Lead Maintainer | The sponsoring Core or Lead Maintainer |
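
The sponsor column can be read as a simple check, shown here as a minimal sketch. The function, role strings and organization names are hypothetical. The sketch assumes that a Lead Maintainer may also sponsor a Maintainer, since Lead Maintainers hold every Core Maintainer privilege. It leaves out the Core Maintainer row, which depends on a majority nomination rather than individual sponsors.

```python
def has_required_sponsors(role: str, sponsors: list[tuple[str, str]]) -> bool:
    """Check the sponsor rule for a nomination.

    Each sponsor is a hypothetical (role, organization) pair.
    """
    roles = {sponsor_role for sponsor_role, _ in sponsors}
    has_core_or_lead = bool(roles & {"core", "lead"})

    if role == "member":
        # Two different organizations imply two different sponsors.
        orgs = {org for r, org in sponsors if r in {"member", "maintainer"}}
        return has_core_or_lead or len(orgs) >= 2
    if role == "maintainer":
        # Assumption: Lead Maintainers count, as they hold Core privileges.
        return has_core_or_lead or "maintainer" in roles
    if role == "moderator":
        return has_core_or_lead
    raise ValueError(f"no sponsor rule sketched for role: {role}")
```

Passing this check only means the nomination has enough sponsors. The comment period and the approving body's decision still apply.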

## Escalation

Decisions are made at the lowest level that owns the matter and are recorded in writing. Maintainers, WG Leads and IG Facilitators handle day-to-day decisions within their scope. Core Maintainers act on escalation, on cross-cutting questions, and where a process requires them, such as specification changes and Maintainer approval. Lead Maintainers act only on contested governance decisions or when Core Maintainers cannot reach a decision. Escalate only when you are blocked, when the decision has project-wide effect, or when a process on these pages requires it.

| Issue type | First escalation | Second escalation | Response time |
| - | - | - | - |
| Technical disagreement in a pull request | Maintainer in scope | Core Maintainer | 5 business days |
| Technical disagreement in a working group | WG Lead | Core Maintainer | 5 business days |
| Technical disagreement in an interest group | IG Facilitator | Core Maintainer | 5 business days |
| Disagreement with a WG Lead or IG Facilitator | Core Maintainer | Lead Maintainer | 7 business days |
| Disagreement with a Maintainer decision | Core Maintainer | Lead Maintainer | 7 business days |
| Disagreement among Core Maintainers | Lead Maintainer | None | 10 business days |
| Code of Conduct violation | Community Moderator | Core Maintainer | Immediate |
| Security issue | Core Maintainer | Lead Maintainer | Immediate |

Report a vulnerability through a private advisory first (see [Reporting a vulnerability](/community/policies#reporting-a-vulnerability)). The security issue row above covers escalation among maintainers once a report exists.

Maintainers who learn of an actively exploited vulnerability or a severe incident must follow the [EU Cyber Resilience Act (CRA) escalation rule](/community/policies#eu-cyber-resilience-act-cra-stewardship). While they fix the problem, they must immediately notify a Core Maintainer or Lead Maintainer in `#security-disclosures` on Discord. That Core Maintainer or Lead Maintainer works with the Linux Foundation CRA steward.

To escalate:

1. Document the decision, the options considered and the points of disagreement.
2. Present that write-up to the escalation authority with a clear request.
3. The escalation authority gives binding guidance, asks for more information, or escalates further.
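
Finding the escalation authority for a given step is a lookup in the escalation table. This minimal sketch restates the table as data. The short issue keys and the function name are hypothetical, and an immediate response is assumed to be written as zero business days.

```python
from typing import Optional

# Hypothetical keys mapped to (escalation path, response time in business days).
# Assumption: 0 stands for "Immediate".
ESCALATION = {
    "pull_request": (("Maintainer in scope", "Core Maintainer"), 5),
    "working_group": (("WG Lead", "Core Maintainer"), 5),
    "interest_group": (("IG Facilitator", "Core Maintainer"), 5),
    "group_lead": (("Core Maintainer", "Lead Maintainer"), 7),
    "maintainer_decision": (("Core Maintainer", "Lead Maintainer"), 7),
    "core_maintainers": (("Lead Maintainer",), 10),
    "code_of_conduct": (("Community Moderator", "Core Maintainer"), 0),
    "security": (("Core Maintainer", "Lead Maintainer"), 0),
}


def next_authority(issue: str, times_escalated: int) -> Optional[str]:
    """Return the next authority, or None when the table lists no further step."""
    path, _response_days = ESCALATION[issue]
    return path[times_escalated] if times_escalated < len(path) else None


print(next_authority("working_group", 0))  # WG Lead
print(next_authority("core_maintainers", 1))  # None
```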

Disputes inside a working or interest group follow [Working Groups and Interest Groups](/community/working-interest-groups#escalation). That page lists the disputes that go straight to Core Maintainers. It also requires that the Core Maintainer designated to resolve a group dispute share no organizational affiliation with the parties.

## Inactivity, stepping down and removal

### Inactivity

Members with no contributions for 3 months may be moved to emeritus status. Returning Members go through a simplified re-familiarization.

Maintainers with no contributions for 6 months may be moved to emeritus status after Core Maintainer review, and the move revokes their merge rights. Returning Maintainers repeat the security and governance onboarding.

Lead Maintainers review a Core Maintainer after 6 months without participation in governance or technical decisions and may move them to emeritus status. Core Maintainers should say early when their availability drops.
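
The inactivity thresholds can be summarized in a minimal sketch. The role strings and names are hypothetical, and the sketch assumes inactivity is counted in whole months.

```python
# Hypothetical keys mapped to (months of inactivity, reviewing body).
# No reviewing body is named for Members, so that entry is None.
INACTIVITY = {
    "member": (3, None),
    "maintainer": (6, "Core Maintainers"),
    "core": (6, "Lead Maintainers"),
}


def may_move_to_emeritus(role: str, months_inactive: int) -> bool:
    """Return True once the role's inactivity threshold has been reached."""
    # Assumption: months_inactive is a count of whole months.
    threshold, _reviewer = INACTIVITY[role]
    return months_inactive >= threshold
```

Reaching a threshold makes the move possible, not automatic.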

### Stepping down

You may step down from any role for any reason. Tell the WG Lead, IG Facilitator, Maintainer or Core Maintainer you work with, hand over open work, and move to emeritus status.

### Emeritus status

Emeritus role-holders keep their recognition in [`MAINTAINERS.md`](https://github.com/modelcontextprotocol/modelcontextprotocol/blob/main/MAINTAINERS.md) and release notes but hold no duties or privileges.

### Removal

A role may be revoked for Code of Conduct violations or sustained non-participation, following appropriate review.