# Design Principles
Source: https://modelcontextprotocol.io/community/design-principles

The core design principles that guide the development of the Model Context Protocol.

These principles guide how we evaluate protocol proposals, weigh tradeoffs, and evolve MCP. They apply to [Specification Enhancement Proposals](/community/sep-guidelines) (SEPs) and [extensions](/extensions/overview), and are distinct from the specification's [architectural design principles](/specification/latest/architecture#design-principles), which describe how servers and clients are built. Core Maintainers cite them when accepting or rejecting SEPs. A proposal that cuts against a principle should say so and argue why. When two principles conflict, they are weighed against each other, not ranked.

## Convergence over choice

There should be one way to solve a problem in MCP. Rather than supporting multiple approaches that fragment the ecosystem, we choose a single well-designed path, accepting harder decisions upfront to deliver a more cohesive protocol.

[Extensions](/extensions/overview) are where convergence gets tested; the specification is where it gets committed.

## Composability over specificity

MCP provides foundational primitives: resources, tools, and prompts. We don't add protocol features for use cases that can be constructed from these existing building blocks. This keeps the surface area small and implementations simple. Extensions like [MCP Apps](/extensions/apps/overview) and [Tasks](/extensions/tasks/overview) capture the recurring patterns that emerge as people build on these primitives.
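
As a minimal sketch, consider a hypothetical request for a dedicated "code review" feature. It could be assembled from one resource, one tool, and one prompt, with no new protocol method. The method names and simplified result shapes below are assumed to follow the specification and should be checked against it. The in-process `handle` function, the file URI, the `count_lines` tool, the `review` prompt, and `build_review` are all hypothetical.

```python
# Hypothetical file store exposed as resources.
FILES = {"file:///demo/app.py": "import os\nprint(os.getcwd())\n"}


def handle(method: str, params: dict) -> dict:
    """Hypothetical in-process stand-in for an MCP server (no transport).

    Assumption: method names and result shapes mirror the specification.
    """
    if method == "resources/read":
        uri = params["uri"]
        return {"contents": [{"uri": uri, "text": FILES[uri]}]}
    if method == "tools/call" and params["name"] == "count_lines":
        count = len(params["arguments"]["source"].splitlines())
        return {"content": [{"type": "text", "text": f"{count} lines"}]}
    if method == "prompts/get" and params["name"] == "review":
        args = params["arguments"]
        text = f"Review this file ({args['stats']}):\n{args['source']}"
        message = {"role": "user", "content": {"type": "text", "text": text}}
        return {"messages": [message]}
    raise ValueError(f"unsupported request: {method}")


def build_review(uri: str) -> list:
    """Hypothetical client workflow composed only from existing primitives."""
    # Resource: fetch the file contents.
    source = handle("resources/read", {"uri": uri})["contents"][0]["text"]
    # Tool: compute a fact about the file.
    result = handle(
        "tools/call", {"name": "count_lines", "arguments": {"source": source}}
    )
    stats = result["content"][0]["text"]
    # Prompt: combine both into messages for the model.
    prompt = handle(
        "prompts/get",
        {"name": "review", "arguments": {"source": source, "stats": stats}},
    )
    return prompt["messages"]


messages = build_review("file:///demo/app.py")
print(messages[0]["content"]["text"])
```

In this sketch the review workflow lives entirely in application code, so clients that never review code have nothing extra to implement.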

## Interoperability over optimization

MCP runs across clients, servers, and models of widely varying sophistication. We favor features that degrade gracefully over those that work only when every participant is equally capable. Capability negotiation makes this concrete: participants declare what they support, and each side adapts to those declarations rather than assuming support.
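
A minimal sketch of graceful degradation on the client side, assuming a server declares a `resources` capability with an optional `subscribe` flag (a shape that should be checked against the specification). The `choose_watch_strategy` helper, its strategy names, and the polling fallback are hypothetical, not something the protocol prescribes.

```python
def choose_watch_strategy(server_capabilities: dict) -> str:
    """Hypothetical helper: decide how to track changes to a resource.

    Assumption: capabilities look like {"resources": {"subscribe": True}}.
    """
    resources = server_capabilities.get("resources")
    if resources is None:
        # Capability not declared: the client must not assume it exists.
        return "unavailable"
    if resources.get("subscribe", False):
        # Richest option: the server can notify the client of changes.
        return "subscribe"
    # Resources exist without subscriptions: re-read them periodically.
    return "poll"


# Three servers of decreasing sophistication, one client code path.
servers = [
    {"resources": {"subscribe": True}},
    {"resources": {}},
    {"tools": {}},
]
strategies = [choose_watch_strategy(caps) for caps in servers]
print(strategies)  # ['subscribe', 'poll', 'unavailable']
```

The `is None` check matters here: an empty `resources` object is read as "supported, with no optional features", which differs from the capability being absent.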

## Stability over velocity

Adding to a protocol as widely adopted as MCP is easy. Removing from it is nearly impossible. Every addition is a permanent commitment and an ongoing cost for the client implementers who must support it. We move deliberately, knowing that "no" today leaves the door open while "yes" closes it forever. We optimize for decades, not quarters. Removal, in the rare cases it happens, follows [Feature Lifecycle and Deprecation](/community/feature-lifecycle).

## Capability over compensation

Models improve faster than protocols evolve. We avoid adding permanent structure to work around limitations that are likely temporary: the limitation fades, but the complexity remains.

This is not license to ignore today's reality. Optional context costs nothing when weaker models can lean on it and stronger ones can ignore it. But when a proposal exists primarily because current models struggle without it, we ask whether models will outgrow the need before the protocol can shed the added weight.
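
One way to picture optional context is the minimal sketch below, which assumes a tool definition can carry extra metadata under `_meta`. The `com.example/usageHint` key, the `search_docs` tool, and the `describe_tool` helper are hypothetical. The point is that the tool works the same whether the hint is shown, ignored, or missing.

```python
# Hypothetical metadata key; not defined by the specification.
HINT_KEY = "com.example/usageHint"

# Hypothetical tool definition. Assumption: `_meta` may hold optional metadata.
tool = {
    "name": "search_docs",
    "description": "Search the documentation.",
    "inputSchema": {
        "type": "object",
        "properties": {"query": {"type": "string"}},
        "required": ["query"],
    },
    "_meta": {HINT_KEY: "Use two or three keywords."},
}


def describe_tool(definition: dict, include_hints: bool) -> str:
    """Hypothetical helper: render the text a client shows to its model."""
    text = f"{definition['name']}: {definition['description']}"
    # The hint is optional, so a missing key is not an error.
    hint = definition.get("_meta", {}).get(HINT_KEY)
    if include_hints and hint:
        text += f" Hint: {hint}"
    return text


for_weaker_model = describe_tool(tool, include_hints=True)
for_stronger_model = describe_tool(tool, include_hints=False)
print(for_weaker_model)
print(for_stronger_model)
```

If models stop needing the hint, a server can drop it without breaking this client. Had the hint been a required field, every implementation would have to keep supporting it.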

## Demonstration over deliberation

MCP values working implementations over theoretical debates, and evidence from real usage over hypothetical arguments. We encourage contributors to prototype rather than design by committee. A SEP needs a working [prototype](/community/sep-guidelines#prototype-requirements) before it can be accepted.

## Pragmatism over purity

MCP makes practical tradeoffs in service of adoption and usability. We don't pursue theoretical elegance at the cost of real-world utility. When a "correct" design creates friction for implementers, we consider whether a "good enough" design better serves the ecosystem. This means accepting some inconsistency, some historical accidents, and some decisions we might make differently with hindsight.

## Standardization over innovation

MCP standardizes patterns that have already proven valuable. We look for conventions that work across multiple implementations and codify them, rather than inventing new paradigms and hoping they'll be adopted. New patterns are best tried in [extensions](/extensions/overview) first.