# Feature Lifecycle and Deprecation
Source: https://modelcontextprotocol.io/community/feature-lifecycle

How individual MCP specification features move through Active, Deprecated, and Removed states, and the timeline implementers can plan against.

This page defines how a feature of the MCP specification is deprecated and
later removed, and the obligations that follow for SDKs. The policy was adopted
by [SEP-2596](/seps/2596), a Specification Enhancement Proposal (SEP), and
changes to it go through a Process SEP. Features in the Deprecated or Removed
state are listed in the
[deprecated registry](/specification/draft/deprecated).

## Scope

This policy governs **features** of the MCP core specification: protocol
messages, capabilities, transports, schema types, and normative behavioral
requirements. The revision lifecycle of the specification document itself
(Draft, Current, Final) is defined in the [versioning guide](/docs/learn/versioning).

## Feature States

A specification feature is in exactly one of three states:

| State | Meaning | Implementer expectation |
| - | - | - |
| **Active** | The feature is part of the Current specification revision. | Implement per the feature's normative requirements. |
| **Deprecated** | The feature remains in the specification but is scheduled for removal. A migration path is documented (see [Deprecating a Feature](#deprecating-a-feature)). | New implementations should not adopt the feature. Existing implementations should migrate before the feature's earliest removal. |
| **Removed** | The feature has been deleted from `draft` and will be absent from the next Current revision. It remains documented in the Final revision it last appeared in. | Implementations targeting that next Current revision must not depend on the feature. |

A Deprecated feature may be restored to Active by a SEP that supersedes the
deprecation SEP and documents the changed circumstances. Restoration follows
the same approval path as deprecation. If the feature is later deprecated
again, the minimum deprecation window in
[Deprecating a Feature](#deprecating-a-feature) is measured afresh from the
revision in which the new deprecation takes effect.
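The three states and the restoration rule can be sketched as a small state
machine. The type names, event names, and revision labels below are
hypothetical, and rejecting every transition out of Removed is an assumption
made because the policy describes none.

```typescript
type FeatureState = "Active" | "Deprecated" | "Removed";
type LifecycleEvent = "deprecate" | "restore" | "remove";

// Hypothetical record: the state plus the revision the window is measured from.
interface FeatureRecord {
  state: FeatureState;
  deprecatedIn?: string;
}

function applyEvent(
  feature: FeatureRecord,
  event: LifecycleEvent,
  revision: string,
): FeatureRecord {
  if (event === "deprecate" && feature.state === "Active") {
    // Every deprecation starts a fresh window at its own revision.
    return { state: "Deprecated", deprecatedIn: revision };
  }
  if (event === "restore" && feature.state === "Deprecated") {
    // Restoration discards the old starting point.
    return { state: "Active" };
  }
  if (event === "remove" && feature.state === "Deprecated") {
    return { ...feature, state: "Removed" };
  }
  // Assumption: transitions the policy does not describe are rejected.
  throw new Error(`cannot ${event} a feature that is ${feature.state}`);
}

// Hypothetical revision labels: deprecate, restore, then deprecate again.
let feature: FeatureRecord = { state: "Active" };
feature = applyEvent(feature, "deprecate", "rev-A");
feature = applyEvent(feature, "restore", "rev-B");
feature = applyEvent(feature, "deprecate", "rev-C");
console.log(feature.deprecatedIn); // prints "rev-C"
```

Time spent Deprecated after `rev-A` does not carry over: the second window
starts at `rev-C`.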

### SDKs

Removal from the specification does not oblige an SDK to drop the feature from
releases. That timeline is governed by the SDK's own revision-support policy.

## Deprecating a Feature

A feature may be proposed for deprecation when:

* it has been superseded by another feature that covers the same use cases,
* it presents a security, privacy, or interoperability risk that cannot be
  mitigated in place,
* ecosystem telemetry or SDK maintainer consensus indicates negligible adoption
  relative to its maintenance cost, or
* the Core Maintainers deem it appropriate for any other reason.

Deprecation requires a SEP (see [SEP Guidelines](/community/sep-guidelines)).
The deprecation SEP must:

1. Identify the feature by name and link to its definition in `schema.ts`
   (where applicable) and the specification prose.
2. State the rationale against the criteria above.
3. Document the migration path, or state explicitly that none is required. If
   the migration path names a replacement feature, that feature must be Active
   in the revision in which the deprecation takes effect; the replacement and
   the deprecation may land in the same revision.
4. Specify the **minimum deprecation window**: the number of months, at least
   twelve, that the feature must remain Deprecated. The feature's **earliest
   removal** is the first specification revision released as Current on or
   after the window elapses.
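The four requirements can be read as a checklist. This is a minimal sketch,
assuming a hypothetical `DeprecationSep` shape and a caller-supplied set of
features that are Active in the target revision; it checks only that each item
is present, and it ignores the expedited-removal exception to the twelve-month
floor.

```typescript
// Hypothetical shape: real SEPs are prose documents, not typed objects.
interface DeprecationSep {
  featureName: string;
  definitionLinks: string[];
  rationale: string;
  migration:
    | { kind: "none" } // explicit statement that no migration is required
    | { kind: "path"; description: string; replacement?: string };
  minimumWindowMonths: number;
}

// Returns a list of problems; an empty list means every check passed.
function checkDeprecationSep(
  sep: DeprecationSep,
  activeInTargetRevision: Set<string>,
): string[] {
  const problems: string[] = [];
  if (sep.featureName === "" || sep.definitionLinks.length === 0) {
    problems.push("feature is not identified and linked");
  }
  if (sep.rationale === "") {
    problems.push("rationale is missing");
  }
  if (sep.migration.kind === "path") {
    const { description, replacement } = sep.migration;
    if (description === "") {
      problems.push("migration path is not documented");
    }
    // A replacement landing in the same revision counts as Active there.
    if (replacement !== undefined && !activeInTargetRevision.has(replacement)) {
      problems.push("replacement is not Active in the target revision");
    }
  }
  if (sep.minimumWindowMonths < 12) {
    problems.push("window is shorter than twelve months");
  }
  return problems;
}

// Hypothetical feature names, for illustration only.
const draftSep: DeprecationSep = {
  featureName: "example/legacy",
  definitionLinks: ["schema.ts"],
  rationale: "superseded",
  migration: { kind: "path", description: "switch calls", replacement: "example/current" },
  minimumWindowMonths: 12,
};
console.log(checkDeprecationSep(draftSep, new Set(["example/current"])).length); // prints 0
```

Modeling the migration as a union makes "none is required" an explicit value
rather than an omitted field, which mirrors the third requirement.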

When the deprecation SEP is accepted, its author makes the following changes
to the draft specification in the SEP's pull request, and the sponsor verifies
them before setting the SEP's status to `final` (see
[SEP Guidelines](/community/sep-guidelines#workflow)):

* Add a `@deprecated` JSDoc tag to the feature's entry in `schema.ts`,
  referencing the deprecation SEP and the revision in which the deprecation
  takes effect.
* Add a deprecation notice with the same information to the feature's
  specification prose.
* Record the deprecation in that revision's `changelog.mdx` under a
  "Deprecated" heading. "Deprecated" and "Removed" are standing changelog
  headings alongside Major/Minor/Other.
* List the feature in the [deprecated registry](#the-deprecated-registry) with
  its deprecation SEP, the revision in which it became Deprecated, its
  migration path, and its earliest removal.
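As a sketch of the `schema.ts` change, the block below tags a
hypothetical request type and renders a matching notice. The type
names, method strings, and notice wording are sample data, and
`SEP-XXXX` and `YYYY-MM-DD` are placeholders.

```typescript
/**
 * Hypothetical request type, for illustration only.
 *
 * @deprecated Deprecated by SEP-XXXX as of revision YYYY-MM-DD.
 * Use {@link ExampleRequest} instead.
 */
interface ExampleLegacyRequest {
  method: "example/legacy";
}

/** Hypothetical replacement for the deprecated request type. */
interface ExampleRequest {
  method: "example/current";
}

// The facts that the tag and the prose notice both carry.
interface DeprecationInfo {
  sep: string;
  revision: string;
}

// Sample wording that references the SEP and the revision.
function deprecationText(info: DeprecationInfo): string {
  return `Deprecated by ${info.sep} as of revision ${info.revision}.`;
}

console.log(deprecationText({ sep: "SEP-XXXX", revision: "YYYY-MM-DD" }));
```

Deriving each notice from one record is one way to keep the SEP and revision
identical everywhere they appear.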

The feature becomes Deprecated when the revision carrying these changes is
released as Current (see the [versioning guide](/docs/learn/versioning)). The
minimum deprecation window is counted from that release, not from the date the
SEP reaches Final.

[SEP-2577](/seps/2577) is a worked example of a deprecation SEP.
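The earliest removal follows from the window's start, its length, and the
release schedule. This is a minimal sketch with hypothetical function names,
revision labels, and dates; counting calendar months in UTC and clamping to the
end of shorter months are assumptions, since the policy does not define either.

```typescript
interface SpecRevision {
  label: string;
  releasedAsCurrent: Date;
}

// Assumption: calendar months in UTC, clamped to the target month's last day.
function addMonthsUtc(start: Date, months: number): Date {
  const year = start.getUTCFullYear();
  const month = start.getUTCMonth() + months;
  // Day 0 of the following month is the last day of the target month.
  const lastDay = new Date(Date.UTC(year, month + 1, 0)).getUTCDate();
  return new Date(Date.UTC(year, month, Math.min(start.getUTCDate(), lastDay)));
}

// First revision released as Current on or after the window elapses, if any.
function earliestRemoval(
  windowStart: Date,
  windowMonths: number,
  revisions: SpecRevision[],
): SpecRevision | undefined {
  const windowEnd = addMonthsUtc(windowStart, windowMonths).getTime();
  return revisions
    .filter((r) => r.releasedAsCurrent.getTime() >= windowEnd)
    .sort((a, b) => a.releasedAsCurrent.getTime() - b.releasedAsCurrent.getTime())[0];
}

// Hypothetical schedule: the deprecation ships in rev-A.
const schedule: SpecRevision[] = [
  { label: "rev-A", releasedAsCurrent: new Date("2030-03-01") },
  { label: "rev-B", releasedAsCurrent: new Date("2030-09-01") },
  { label: "rev-C", releasedAsCurrent: new Date("2031-02-15") },
  { label: "rev-D", releasedAsCurrent: new Date("2031-06-01") },
];
const removal = earliestRemoval(schedule[0].releasedAsCurrent, 12, schedule);
console.log(removal?.label); // prints "rev-D"
```

The starting point matters: had the SEP reached Final on 2030-01-10, counting
from that date would end the window on 2031-01-10 and wrongly select `rev-C`.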

## The Deprecated Registry

[`docs/specification/draft/deprecated.mdx`](/specification/draft/deprecated) is
the single list of every feature in a Deprecated or Removed state.
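Because the registry is a single list, an implementer can audit a codebase
against it. The sketch below assumes the entries have been transcribed into a
hypothetical `RegistryEntry` shape; the field names, messages, and sample
values are illustrative, not the format of `deprecated.mdx`.

```typescript
// Hypothetical shape holding the details recorded for each listed feature.
interface RegistryEntry {
  feature: string;
  state: "Deprecated" | "Removed";
  sep: string;
  deprecatedIn: string;
  migrationPath: string;
  earliestRemoval: string;
}

// Reports each used feature that appears in the registry.
function auditUsage(used: string[], registry: RegistryEntry[]): string[] {
  const byName = new Map(registry.map((e) => [e.feature, e] as const));
  const findings: string[] = [];
  for (const featureName of used) {
    const entry = byName.get(featureName);
    if (entry === undefined) continue; // not listed: nothing to report
    findings.push(
      entry.state === "Removed"
        ? `${featureName}: removed (${entry.sep})`
        : `${featureName}: migrate before ${entry.earliestRemoval} (${entry.migrationPath})`,
    );
  }
  return findings;
}

// Hypothetical entry with placeholder values.
const registry: RegistryEntry[] = [
  {
    feature: "example/legacy",
    state: "Deprecated",
    sep: "SEP-XXXX",
    deprecatedIn: "rev-A",
    migrationPath: "use example/current",
    earliestRemoval: "rev-D",
  },
];
console.log(auditUsage(["example/legacy", "example/current"], registry)[0]);
// prints "example/legacy: migrate before rev-D (use example/current)"
```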

## Tier 1 SDK Obligations

Once the revision in which a feature becomes Deprecated is released as Current,
Tier 1 SDKs:

* Must mark the corresponding API surface deprecated using the language's
  native mechanism (for example `@Deprecated` in Java, `[Obsolete]` in .NET,
  `@deprecated` JSDoc in TypeScript, the `Deprecated:` doc convention in Go) in
  their next release, referencing the deprecation SEP and the earliest removal
  date where the mechanism permits.
* Should emit a runtime warning when a deprecated feature is exercised, using
  the language's idiomatic mechanism (for example Python's
  `DeprecationWarning`, Node.js's `process.emitWarning`, or a configurable
  logger).
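Both obligations can be sketched together using the configurable-logger option.
`ExampleClient`, its methods, and the message wording are hypothetical and do
not belong to any MCP SDK; warning only once per feature is a design
assumption, not a requirement of the policy.

```typescript
type WarnFn = (message: string) => void;

// Hypothetical SDK client, for illustration only.
class ExampleClient {
  private readonly warn: WarnFn;
  private readonly warned = new Set<string>();

  // The sink is configurable; console.warn is only the default.
  constructor(warn: WarnFn = console.warn) {
    this.warn = warn;
  }

  // Assumption: warn once per feature per client to avoid flooding logs.
  private warnDeprecated(feature: string, sep: string, removal: string): void {
    if (this.warned.has(feature)) return;
    this.warned.add(feature);
    this.warn(`${feature} is deprecated (${sep}); earliest removal: ${removal}`);
  }

  /**
   * @deprecated See SEP-XXXX. Earliest removal: YYYY-MM-DD.
   * Use {@link ExampleClient.currentCall} instead.
   */
  legacyCall(): string {
    this.warnDeprecated("example/legacy", "SEP-XXXX", "YYYY-MM-DD");
    return this.currentCall();
  }

  currentCall(): string {
    return "ok";
  }
}

// Collect warnings in an array instead of printing them.
const messages: string[] = [];
const client = new ExampleClient((m) => messages.push(m));
client.legacyCall();
client.legacyCall();
console.log(messages.length); // prints 1
```

The JSDoc tag reaches developers in their editor, while the runtime warning
reaches code that is already deployed. On Node.js, the sink could be
`(m) => process.emitWarning(m, "DeprecationWarning")`.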

A Tier 1 SDK that consistently fails to surface a feature's deprecation is
subject to [tier relegation](/community/sdk-tiers#tier-relegation).

## Removing a Feature

After the minimum deprecation window has elapsed, Core Maintainers may remove
the feature when preparing a release. The removal is recorded in
`changelog.mdx` under the "Removed" heading and in the
[registry](#the-deprecated-registry). Any change to the terms of the original
deprecation or removal requires a SEP; examples include extending the timeline,
shortening it ([Expedited Removal](#expedited-removal)), or restoring the
feature to Active ([Feature States](#feature-states)). A feature may remain
Deprecated indefinitely.
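An elapsed window permits removal but does not trigger it. This minimal sketch
uses a hypothetical function and dates, and assumes the window's end is
compared with the release date of the revision being prepared, in line with the
definition of earliest removal.

```typescript
// Hypothetical helper: state of a Deprecated feature in the release being prepared.
function stateInRelease(
  windowEnd: Date,
  releaseDate: Date,
  maintainersChooseRemoval: boolean,
): "Deprecated" | "Removed" {
  // Without a Core Maintainer decision, the feature simply stays Deprecated.
  if (!maintainersChooseRemoval) return "Deprecated";
  // Assumption: eligibility is judged at the release date, inclusive.
  if (releaseDate.getTime() < windowEnd.getTime()) {
    throw new Error("window has not elapsed; shortening it requires a SEP");
  }
  return "Removed";
}

// Hypothetical dates.
const windowEnd = new Date("2031-03-01");
console.log(stateInRelease(windowEnd, new Date("2035-01-01"), false)); // prints "Deprecated"
console.log(stateInRelease(windowEnd, new Date("2031-06-01"), true)); // prints "Removed"
```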

## Expedited Removal

The twelve-month minimum window may be shortened when the feature presents an
active security risk, meaning a vulnerability with a published security
advisory or documented in-the-wild exploitation for which no in-place
mitigation exists. Shortening the window requires Core Maintainer approval
under the [governance decision process](/community/governance#decision-process).
The approval is recorded in the deprecation SEP or, where the risk surfaces
after that SEP is already Final, in a short expedited-removal SEP that
references it. The shortened window must still provide at least ninety days
between the feature becoming Deprecated and its earliest removal.
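The conditions for an expedited removal combine as in the sketch below. The
field names and dates are hypothetical, and it assumes that "no in-place
mitigation exists" applies to both the advisory case and the exploitation case.

```typescript
// Hypothetical summary of an expedited-removal request.
interface ExpeditedRequest {
  publishedAdvisory: boolean;
  exploitedInTheWild: boolean;
  inPlaceMitigationExists: boolean;
  coreMaintainerApproval: boolean;
  deprecatedOn: Date;
  earliestRemovalOn: Date;
}

const MS_PER_DAY = 24 * 60 * 60 * 1000;

function expeditedRemovalAllowed(req: ExpeditedRequest): boolean {
  // Assumption: the mitigation clause qualifies both kinds of evidence.
  const activeRisk =
    (req.publishedAdvisory || req.exploitedInTheWild) &&
    !req.inPlaceMitigationExists;
  // Date-only ISO strings parse as UTC midnight, so this is a whole number below.
  const days =
    (req.earliestRemovalOn.getTime() - req.deprecatedOn.getTime()) / MS_PER_DAY;
  return activeRisk && req.coreMaintainerApproval && days >= 90;
}

// Hypothetical dates exactly ninety days apart.
const expedited: ExpeditedRequest = {
  publishedAdvisory: true,
  exploitedInTheWild: false,
  inPlaceMitigationExists: false,
  coreMaintainerApproval: true,
  deprecatedOn: new Date("2030-03-01"),
  earliestRemovalOn: new Date("2030-05-30"),
};
console.log(expeditedRemovalAllowed(expedited)); // prints true
```

Moving `earliestRemovalOn` one day earlier leaves 89 days, so the same request
would be rejected.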

## Roles

Any contributor may propose a deprecation, extension, or restoration through
a SEP with a sponsor (see [SEP Guidelines](/community/sep-guidelines#sponsors)).
Core Maintainers approve deprecations, removal timing, extensions,
restorations, and expedited removals under the
[governance decision process](/community/governance#decision-process), subject
to Lead Maintainer veto (see [Governance](/community/governance#roles)).