# Governance and Stewardship
Source: https://modelcontextprotocol.io/community/governance

Learn about the Model Context Protocol's governance structure and how to participate in the community

The Model Context Protocol (MCP) follows a formal governance model to ensure transparent decision-making and community participation. This document outlines how the project is organized and how decisions are made.

## General Project Policies

Model Context Protocol has been established as **Model Context Protocol a Series of LF Projects, LLC**. Policies applicable to Model Context Protocol and participants in Model Context Protocol, including guidelines on the usage of trademarks, are located at [https://www.lfprojects.org/policies/](https://www.lfprojects.org/policies/). Governance changes approved as per the provisions of this governance document must also be approved by LF Projects, LLC.

Model Context Protocol participants acknowledge that the copyright in all new contributions will be retained by the copyright holder as independent works of authorship and that no contributor or copyright holder will be required to assign copyrights to the project.

Except as described below, all code and specification contributions to the project must be made using the Apache License, Version 2.0 (available here: [https://www.apache.org/licenses/LICENSE-2.0](https://www.apache.org/licenses/LICENSE-2.0)) (the "Project License").

All outbound code and specifications will be made available under the Project License. The Core Maintainers may approve the use of an alternative open license or licenses for inbound or outbound contributions on an exception basis.

All documentation (excluding specifications) will be made available under the Creative Commons Attribution 4.0 International license, available at [https://creativecommons.org/licenses/by/4.0](https://creativecommons.org/licenses/by/4.0).

## Technical Governance

The MCP project adopts a hierarchical structure, similar to Python, PyTorch, and other open source projects:

| Role | Scope |
| - | - |
| **Lead Maintainers (BDFL)** | Final decision authority |
| **Core Maintainers** | Overall project direction |
| **Maintainers** | Working Groups, SDKs, components |
| **Contributors** | Issues, PRs, discussions |

* **Contributors** file issues, make pull requests, and contribute to the project.
* **Maintainers** drive components within the MCP project, such as SDKs, documentation, and Working Groups.
* **Core Maintainers** drive the overall project direction and oversee contributors and maintainers.
* **Lead Maintainers** are the final decision makers (a role also known as BDFL, or Benevolent Dictator for Life).

Together, Maintainers, Core Maintainers, and Lead Maintainers form the **MCP Steering Group**.

All maintainers are expected to have a strong bias towards MCP's design philosophy. Membership in the technical governance process is for individuals, not companies: no seats are reserved for specific companies, and membership belongs to the person rather than to their employer.

### Communication Channels

Technical governance is facilitated through a shared [Discord server](https://discord.gg/modelcontextprotocol) for all maintainers. Each maintainer group can choose additional communication channels, but all decisions and their supporting discussions must be recorded and made transparently available on the Discord server.

### Roles

The [Contributor Ladder](/community/contributor-ladder) is the canonical definition of each role: its requirements, responsibilities, privileges, advancement process, and inactivity policy. This section gives a conceptual overview of how the roles relate to governance.

**Maintainers** steward specific areas such as SDKs, documentation, or [Working Groups](/community/working-interest-groups). They make decisions for their area independently and escalate to Core Maintainers when needed. Maintainers have write access to their respective repositories.

**Core Maintainers** steer the MCP specification and overall project direction. They can veto Maintainer decisions by majority vote, resolve disputes, and appoint or remove Maintainers. Core Maintainers have admin access to all MCP repositories but use the same pull-request workflow as outside contributors.

**Lead Maintainers** hold final authority and can veto any decision by Core Maintainers or Maintainers; this role is commonly known as Benevolent Dictator for Life (BDFL). Lead Maintainers appoint and remove Core Maintainers and are administrators on all project infrastructure. They are part of the Core Maintainer group and are expected to articulate their reasoning publicly.

The [Contributor Ladder](/community/contributor-ladder) also defines the **Member** and **Community Moderator** roles, which sit outside the Steering Group.
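
The Steering Group membership and veto rules above can be sketched as code. This is an illustrative model, not official MCP tooling: `Role`, `in_steering_group`, and `is_vetoed` are hypothetical names.

```python
from enum import Enum, auto


class Role(Enum):
    """Hypothetical enumeration of the roles named in this document."""
    CONTRIBUTOR = auto()
    MEMBER = auto()
    COMMUNITY_MODERATOR = auto()
    MAINTAINER = auto()
    CORE_MAINTAINER = auto()
    LEAD_MAINTAINER = auto()


STEERING_GROUP = {Role.MAINTAINER, Role.CORE_MAINTAINER, Role.LEAD_MAINTAINER}


def in_steering_group(role: Role) -> bool:
    """Return True if the role belongs to the MCP Steering Group."""
    return role in STEERING_GROUP


def is_vetoed(decided_by: Role, lead_veto: bool,
              core_majority_veto: bool) -> bool:
    """Return True if a decision is overturned (hypothetical helper)."""
    # Lead Maintainers can veto Core Maintainer and Maintainer decisions.
    if lead_veto and decided_by in (Role.MAINTAINER, Role.CORE_MAINTAINER):
        return True
    # Core Maintainers can veto Maintainer decisions by majority vote.
    if decided_by is Role.MAINTAINER:
        return core_majority_veto
    return False


print(is_vetoed(Role.MAINTAINER, False, core_majority_veto=True))   # True
print(is_vetoed(Role.MAINTAINER, False, core_majority_veto=False))  # False
```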

### Decision Process

The Core Maintainer group meets every two weeks to discuss and vote on proposals and to address other topics as needed. Smaller proposals can be discussed and voted on in the shared Discord server.

The Lead Maintainer, Core Maintainer, and Maintainer groups should attempt to meet in person every three to six months.

### Amendments

Only Lead Maintainers can propose amendments to this governance structure. An amendment takes effect when two-thirds of all Core Maintainers approve it.

An amendment proposal must:

1. Be submitted in writing, with a clear rationale for the change.
2. Include the specific language that modifies the existing governance provisions.
3. Allow a comment period of at least five days before the vote.
4. Be decided by a recorded vote of the Core Maintainers.

Approved amendments also need the approval of LF Projects, LLC, as described in [General Project Policies](#general-project-policies).
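
The amendment requirements above can be sketched as a single check. This is a minimal sketch, not official MCP tooling: `Amendment`, `votes_needed`, `takes_effect`, and the sample dates are hypothetical, and it assumes that "two-thirds" means at least two-thirds and that the comment period is counted in calendar days.

```python
from dataclasses import dataclass
from datetime import date


@dataclass
class Amendment:
    """Hypothetical record of an amendment proposal."""
    proposed_by_lead: bool       # only Lead Maintainers can propose
    has_written_rationale: bool  # requirement 1
    has_specific_language: bool  # requirement 2
    comments_opened: date        # requirement 3
    vote_date: date
    vote_recorded: bool          # requirement 4
    approvals: int
    lf_projects_approved: bool


def votes_needed(core_total: int) -> int:
    """Smallest vote count reaching two-thirds of all Core Maintainers."""
    # Integer ceiling of 2 * core_total / 3; assumes "at least two-thirds".
    return -(-2 * core_total // 3)


def takes_effect(a: Amendment, core_total: int) -> bool:
    """Return True only if every requirement is satisfied."""
    # Assumption: the five-day comment period is in calendar days.
    comment_days = (a.vote_date - a.comments_opened).days
    return (a.proposed_by_lead
            and a.has_written_rationale
            and a.has_specific_language
            and comment_days >= 5
            and a.vote_recorded
            and a.approvals >= votes_needed(core_total)
            and a.lf_projects_approved)


# Hypothetical proposal: five days of comments, six approvals out of eight.
proposal = Amendment(True, True, True, date(2025, 1, 6), date(2025, 1, 11),
                     True, approvals=6, lf_projects_approved=True)
print(votes_needed(8))            # 6
print(takes_effect(proposal, 8))  # True
```

Because the threshold is measured against all Core Maintainers, an abstention or absence has the same effect as a vote against. Lead Maintainers are part of the Core Maintainer group, so this sketch assumes `core_total` includes them.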

## Processes

Core Maintainers and Lead Maintainers are responsible for all aspects of Model Context Protocol, including documentation, issues, content suggestions, and everything else under the [MCP project](https://github.com/modelcontextprotocol). Maintainers are responsible for documentation, issues, and content suggestions in their own area of the MCP project, but are encouraged to take part in general maintenance across the project.

Maintainers, Core Maintainers, and Lead Maintainers should use the same contribution process as external contributors rather than making direct changes to repositories. This makes the intent of each change visible and creates an opportunity for discussion.

### Working Groups and Interest Groups

MCP collaboration and contributions are organized around two structures: [Working Groups and Interest Groups](/community/working-interest-groups).

* **Interest Groups** use open discussion to identify and articulate problems that MCP should address.
* **Working Groups** develop concrete solutions by producing deliverables such as SEPs or implementations.

For details on how to create, participate in, and facilitate these groups, see the [Working and Interest Groups](/community/working-interest-groups) documentation.

### Specification Enhancement Proposals (SEPs)

Proposed changes to the specification must be submitted as [Specification Enhancement Proposals (SEPs)](/community/sep-guidelines). SEPs are the primary mechanism for proposing major new features, collecting community input, and documenting design decisions.

For the complete SEP process, format requirements, and status workflow, see the [SEP Guidelines](/community/sep-guidelines).

### Maintenance Responsibilities

Components without dedicated maintainers (such as documentation) fall under Core Maintainer responsibility. Changes to these components follow the standard contribution guidelines through pull requests, with maintainers handling reviews and escalating any significant changes to Core Maintainer review.

Core Maintainers and Maintainers are encouraged to improve any part of the MCP project, regardless of formal maintenance assignments.

## Communication

### Core Maintainer Meetings

The Core Maintainer group meets every two weeks to discuss proposals and the project. Notes on proposals should be made public. The group will strive to meet in person every three to six months.

### Public Chat

The MCP project maintains a [public Discord server](https://discord.gg/modelcontextprotocol) with open chats for interest groups. The MCP project may have private channels for certain communications.

## Nominating, Confirming, and Removing Maintainers

Membership in maintainer groups is granted on merit to **individuals** who have demonstrated expertise and alignment with MCP's direction. Membership is associated with the person, not their employer, and has no term limit.

The nomination process, sponsorship requirements, review timeline, and inactivity criteria for each role are defined in the [Contributor Ladder's Advancement Process](/community/contributor-ladder#advancement-process).

## Current Lead Maintainers

* David Soria Parra
* Den Delimarsky

## Current Core Maintainers

* Peter Alexander
* Caitie McCaffrey
* Kurtis Van Gent
* Clare Liguori
* Paul Carleton
* Nick Cooper

## Emeritus

* Justin Spahr-Summers (Co-Inventor, Lead Maintainer Emeritus)
* Basil Hosmer (Core Maintainer Emeritus)
* Che Liu (Core Maintainer Emeritus)
* Nick Aldridge (Core Maintainer Emeritus)

## Current Maintainers and Working Groups

Refer to [the maintainer list](https://github.com/modelcontextprotocol/modelcontextprotocol/blob/main/MAINTAINERS.md).