# Project Policies
Source: https://modelcontextprotocol.io/community/policies

The standing policies that apply to everyone who takes part in the MCP project, and where each one is defined.

This page lists the policies that apply to everyone who takes part in the MCP project: in meetings, on Discord, and in every repository under the [`modelcontextprotocol`](https://github.com/modelcontextprotocol) organization. Group Leads and Facilitators link to it from meeting agendas.

## Code of Conduct

The [Code of Conduct](https://github.com/modelcontextprotocol/modelcontextprotocol/blob/main/CODE_OF_CONDUCT.md) governs every channel, repository, and meeting. Send reports to [mcp-coc@anthropic.com](mailto:mcp-coc@anthropic.com). The [Community Moderators](https://github.com/modelcontextprotocol/modelcontextprotocol/blob/main/MAINTAINERS.md#community-moderators) handle reports under the [Contributor Ladder](/community/contributor-ladder#community-moderator) and escalate them to Core Maintainers when needed.

## Antitrust

Participants often work for competing organizations. MCP is organized as Model Context Protocol a Series of LF Projects, LLC, so the [LF Projects policies](https://www.lfprojects.org/policies/), including its antitrust policy, apply to all participants. The project's own [Antitrust Policy](/community/antitrust) sets out how meetings and standard-setting discussions are conducted.

## Licensing and intellectual property

Code and specification contributions are made under the Apache License 2.0, and other documentation is contributed under CC-BY-4.0. Neither requires copyright assignment. The governing text is [General Project Policies](/community/governance#general-project-policies).

## AI-assisted contributions

The [AI Contribution Policy](/community/ai-policy) sets out the rules for using AI when contributing to the project.

## Reporting a vulnerability

> [!WARNING]
>
> Do not report security issues in public issues, discussions or pull requests.

Open a private advisory on the affected repository at `github.com/modelcontextprotocol/<repo>/security/advisories/new`. Private vulnerability reporting is enabled on the specification repository and on every official SDK and project repository.

Before filing, read [SECURITY.md](https://github.com/modelcontextprotocol/modelcontextprotocol/blob/main/SECURITY.md). It says [what to include](https://github.com/modelcontextprotocol/modelcontextprotocol/blob/main/SECURITY.md#what-to-include), describes the [trust model and the behaviors that are intentional rather than vulnerabilities](https://github.com/modelcontextprotocol/modelcontextprotocol/blob/main/SECURITY.md#intended-behaviors-and-trust-model) (stdio command execution, denial of service by a stdio peer, server side effects, LLM-driven tool invocation), and lists [what remains in scope](https://github.com/modelcontextprotocol/modelcontextprotocol/blob/main/SECURITY.md#what-remains-in-scope).

A private advisory is also the project's emergency security reporting mechanism: report actively exploited vulnerabilities and severe incidents the same way, on the affected repository. State at the start of the report that the vulnerability is being actively exploited or that an incident is under way.
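As a minimal sketch of these two rules, the snippet builds the advisory URL for a repository and puts the emergency notice ahead of the report body. The helper names, the wording of the notices, and the `https://` scheme are assumptions for illustration, not project tooling or a required template.

```python
from urllib.parse import quote

# Assumption: the URL pattern from this page, with https:// added.
ORG_URL = "https://github.com/modelcontextprotocol"


def advisory_url(repo: str) -> str:
    """Hypothetical helper: URL of the private advisory form for `repo`."""
    # Percent-encode the name so it stays a single path segment.
    return f"{ORG_URL}/{quote(repo, safe='')}/security/advisories/new"


def draft_report(body: str, *, actively_exploited: bool = False,
                 incident_under_way: bool = False) -> str:
    """Hypothetical helper: place any emergency notice before the body."""
    notices = []
    # The notice wording is illustrative; the policy only fixes its position.
    if actively_exploited:
        notices.append("This vulnerability is being actively exploited.")
    if incident_under_way:
        notices.append("An incident is under way.")
    # Notices come first, separated from the body by blank lines.
    return "\n\n".join(notices + [body])


# The specification repository shares its name with the organization.
print(advisory_url("modelcontextprotocol"))
print(draft_report("Steps to reproduce follow.", actively_exploited=True))
```

The report body itself should still follow what SECURITY.md asks reporters to include.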

The maintainers who receive a report coordinate the fix and advisory across every affected SDK so that advisories are released together. When the root cause is in the specification, they also raise the issue with the specification maintainers (see [SDK Vulnerability Disclosure](https://github.com/modelcontextprotocol/modelcontextprotocol/blob/main/SECURITY.md#sdk-vulnerability-disclosure)). CVEs are assigned through GitHub's CVE Numbering Authority (CNA). Questions that are not themselves reports, including which repository to file against, go to the [Security Interest Group](/community/interest-groups/security) in `#security-ig`.

## EU Cyber Resilience Act (CRA) stewardship

The Model Context Protocol project publishes software, including the official SDKs, that is ultimately intended for commercial activities. The project is supported under the [Linux Foundation CRA stewardship framework](https://www.linuxfoundation.org/security). See the Linux Foundation's [CRA guidance for open source projects](https://bestpractices.linuxfoundation.org/regulatory/cra/index.html) for more on what the CRA asks of projects like this one.

Maintainers who learn of an actively exploited vulnerability or a severe incident, such as a compromise of the release process, must immediately notify a Core Maintainer or Lead Maintainer in `#security-disclosures` on [Discord](/community/communication#discord). They do this while fixing the problem, never instead of fixing it. That Core Maintainer or Lead Maintainer contacts the Linux Foundation CRA steward at [steward@linuxfoundation.org](mailto:steward@linuxfoundation.org) and works with the steward from then on, so the project speaks to the steward with one voice.

The CRA sets short deadlines for the steward's reports, starting with an early warning within 24 hours and a fuller notification within 72 hours. The advisory, if there is one, records when the project first learned of the problem and when the steward was notified.

A vulnerability with no evidence of exploitation is not a CRA escalation event. Maintainers other than the notified Core Maintainer or Lead Maintainer do not contact the steward directly, and reporters must use a private advisory.
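The escalation test and the two deadlines in this section can be sketched as follows. The `Finding` type and the function names are hypothetical. The sketch returns both deadlines as durations; this page does not state when the clock starts.

```python
from dataclasses import dataclass
from datetime import timedelta
from typing import Dict, Optional


@dataclass(frozen=True)
class Finding:
    """Hypothetical record of a security problem."""
    actively_exploited: bool
    severe_incident: bool  # e.g. a compromise of the release process


def is_escalation_event(finding: Finding) -> bool:
    # A vulnerability with no evidence of exploitation does not escalate.
    return finding.actively_exploited or finding.severe_incident


def steward_deadlines(finding: Finding) -> Optional[Dict[str, timedelta]]:
    """Return the first two report deadlines, or None if nothing escalates."""
    if not is_escalation_event(finding):
        return None
    return {
        "early_warning": timedelta(hours=24),
        "notification": timedelta(hours=72),
    }


# Hypothetical finding, for illustration only.
finding = Finding(
    actively_exploited=True,
    severe_incident=False,
)
deadlines = steward_deadlines(finding)
for name, due in deadlines.items():
    print(name, due)
# early_warning 1 day, 0:00:00
# notification 3 days, 0:00:00
```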

## Communication and records

[Communication](/community/communication) sets out which channel is for what, when a channel may be private, and where decisions are recorded.