# Release Cycle
Source: https://modelcontextprotocol.io/community/release-cycle

Release milestones and deadlines for SEP authors and SDK maintainers.

MCP specification releases are published every six months, generally on the last Tuesday of March and September.

## Schedule

Each release has an eight-month cycle. Planning for the next release starts **2 months** before the current release is published. [Release managers](/community/contributor-ladder#release-managers) publish the exact milestone dates for each release on the [releases page](https://voting.modelcontextprotocol.io/p/releases) at the start of planning. Milestone intervals are measured in calendar months.

Specification versions use the release date in [`YYYY-MM-DD` format](/docs/learn/versioning).
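
As a rough illustration, the sketch below computes the last Tuesday of March and September and formats each date as a version string. The function names and the example year are hypothetical. The result is only the usual date, and the dates on the releases page take precedence.

```python
import calendar
from datetime import date, timedelta


def last_tuesday(year: int, month: int) -> date:
    """Return the last Tuesday of a month (hypothetical helper)."""
    last_day = date(year, month, calendar.monthrange(year, month)[1])
    # Step back from the last day of the month to the nearest Tuesday.
    return last_day - timedelta(days=(last_day.weekday() - calendar.TUESDAY) % 7)


def usual_versions(year: int) -> list[str]:
    """Return the usual March and September dates as YYYY-MM-DD strings."""
    return [last_tuesday(year, month).isoformat() for month in (3, 9)]


# Assumption: 2027 is an example year, not an announced schedule.
print(usual_versions(2027))  # ['2027-03-30', '2027-09-28']
```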

![March and September release cycles, each with planning, Core Maintainer review, and stabilization. The cycles overlap by two months, and releases are six months apart.](https://mintcdn.com/mcp/DlhTaFDK8kDED8OR/images/release-cycle-timeline-light.svg?fit=max\&auto=format\&n=DlhTaFDK8kDED8OR\&q=85\&s=6dc770fc8b4f5f5946565b53b831b99b)

Eight-month cycles overlap by two months. Releases are six months apart.

## Milestones

| Milestone | Before release | Outcome |
| - | - | - |
| Planning begins | 8 months | Core Maintainers propose a roadmap and gather feedback from maintainers and working groups. |
| Core Maintainer review opens | 6 months | Priorities are published and scheduled SEP reviews begin. |
| Soft freeze | 2.5 months | Review closes. Included SEPs must be [Final](/community/sep-guidelines#workflow) and merged. |
| Next-cycle planning begins | 2 months | Planning for the following release starts. |
| SDK beta | 1.5 months | Tier 1 SDKs publish betas supporting the frozen specification. |
| Hard freeze | 1 month | Specification changes are restricted to critical fixes. |
| Release | 0 months | The specification, release notes, implementation and migration guidance, and SDK readiness summary are published. |
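
The offsets in the table can be turned into estimated dates by counting calendar months back from the release. This minimal sketch makes two assumptions that the policy does not state: half a month is 15 days, and a day that does not exist in the target month moves to that month's last day. The helper names and the release date are hypothetical.

```python
import calendar
from datetime import date, timedelta

# Months before release, taken from the milestone table.
OFFSETS = {
    "Planning begins": 8,
    "Core Maintainer review opens": 6,
    "Soft freeze": 2.5,
    "Next-cycle planning begins": 2,
    "SDK beta": 1.5,
    "Hard freeze": 1,
    "Release": 0,
}
HALF_MONTH = timedelta(days=15)  # Assumption: half a month is 15 days.


def months_before(day: date, months: int) -> date:
    """Move back whole calendar months (hypothetical helper)."""
    year, month_index = divmod(day.year * 12 + day.month - 1 - months, 12)
    month = month_index + 1
    # Assumption: clamp to the last day of a shorter month.
    return date(year, month, min(day.day, calendar.monthrange(year, month)[1]))


def estimate_milestones(release: date) -> dict[str, date]:
    """Estimate each milestone date from the release date."""
    estimates = {}
    for name, offset in OFFSETS.items():
        whole = int(offset)
        day = months_before(release, whole)
        estimates[name] = day if offset == whole else day - HALF_MONTH
    return estimates


# Assumption: example release date.
print(estimate_milestones(date(2027, 9, 28))["Soft freeze"])  # 2027-07-13
```

These estimates can help with early planning, but they can differ from the exact dates that release managers publish.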

During planning, Core Maintainers publish priorities for the next six to twelve months in the [roadmap](/development/roadmap), along with dependencies across working groups and SDKs. Proposals that align with the roadmap receive review priority, but a place on the roadmap does not guarantee acceptance or inclusion in a particular release.

### Soft freeze

At soft freeze, **2.5 months** before release, the release scope is fixed:

* Release managers publish the frozen scope and the list of deferred proposals.
* Until hard freeze, only bug fixes, polish, and clarifications within that scope can be merged.
* New features and substantial redesigns move to a later cycle.

### Hard freeze

From hard freeze, **1 month** before release, only critical fixes can change the specification:

* A critical fix addresses a critical security vulnerability or a defect in correctness or interoperability that blocks the release.
* Each fix follows the [critical fix procedure](#critical-fixes).
* More than half of the [Core Maintainers](/community/sep-guidelines#review-and-acceptance) must approve each fix in a recorded vote.
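
The soft-freeze and hard-freeze rules can be sketched as a single merge check. All names are hypothetical. The sketch assumes that a critical fix also counts as a bug fix during soft freeze, and that the caller supplies the number of Core Maintainers against which the majority is measured.

```python
from enum import Enum, auto


class Freeze(Enum):
    SOFT = auto()
    HARD = auto()


class Change(Enum):
    FEATURE = auto()
    REDESIGN = auto()
    BUG_FIX = auto()
    POLISH = auto()
    CLARIFICATION = auto()
    CRITICAL_FIX = auto()


# Assumption: a critical fix is treated as a bug fix during soft freeze.
SOFT_FREEZE_ALLOWED = {
    Change.BUG_FIX,
    Change.POLISH,
    Change.CLARIFICATION,
    Change.CRITICAL_FIX,
}


def has_majority(approvals: int, core_maintainers: int) -> bool:
    """Return True only for strictly more than half."""
    return 2 * approvals > core_maintainers


def freeze_allows(
    freeze: Freeze,
    change: Change,
    in_scope: bool = True,
    approvals: int = 0,
    core_maintainers: int = 0,
) -> bool:
    """Check a change against the active freeze (hypothetical helper)."""
    if freeze is Freeze.SOFT:
        return in_scope and change in SOFT_FREEZE_ALLOWED
    return change is Change.CRITICAL_FIX and has_majority(approvals, core_maintainers)


# Assumption: eight Core Maintainers is an example count.
print(has_majority(4, 8))  # False
print(has_majority(5, 8))  # True
```

With an even number of Core Maintainers, approval from exactly half is not enough.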

## SEP review and inclusion

Sponsorship, submission, and finalization follow the [SEP workflow](/community/sep-guidelines#workflow). A working group lead or Core Maintainer submits proposals to the [SEP review queue](https://voting.modelcontextprotocol.io/p/seps). The queue accepts submissions year-round. Submitting a proposal does not guarantee review time or inclusion in a release.

### SEP review queue

Release managers maintain the SEP review queue. Each entry records:

* A link to the proposal
* The sponsoring group and its representative
* The sponsor, if one is assigned
* Whether the request is for formal review or pre-review
* The readiness date, roadmap alignment, and target review cycle

An entry for formal review links to the SEP pull request in the [specification repository](https://github.com/modelcontextprotocol/modelcontextprotocol). This includes [Extensions Track](/community/sep-guidelines#sep-types) SEPs, which are proposed in the specification repository and not in an extension repository. An entry for pre-review can link to an early proposal anywhere, such as a working group or extension repository. That proposal does not need a SEP number or the sponsoring group's approval yet.

A working group lead or Core Maintainer can request a pre-review to discuss a proposal's direction, dependencies, and major concerns before the proposal is complete. A pre-review gives authors feedback but does not approve the proposal or reserve a place in a release.
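
One way to picture a queue entry is as a record with the fields listed above and a link rule that depends on the request type. This sketch is not the queue's actual schema. The field names, the example values, and the pull request URL pattern are assumptions.

```python
import re
from dataclasses import dataclass
from datetime import date
from typing import Optional

# Assumption: pull request links follow the standard GitHub URL form.
SPEC_PULL_REQUEST = re.compile(
    r"https://github\.com/modelcontextprotocol/modelcontextprotocol/pull/\d+"
)


@dataclass(frozen=True)
class QueueEntry:
    """Hypothetical model of one SEP review queue entry."""

    link: str
    sponsoring_group: str
    representative: str
    sponsor: Optional[str]  # None until a sponsor is assigned.
    formal_review: bool  # False means pre-review.
    readiness_date: date
    roadmap_aligned: bool
    target_cycle: str


def link_is_acceptable(entry: QueueEntry) -> bool:
    """Formal reviews need a specification pull request; pre-reviews need any link."""
    if entry.formal_review:
        return SPEC_PULL_REQUEST.fullmatch(entry.link) is not None
    return bool(entry.link)


# Assumption: every value below is a placeholder.
draft = QueueEntry(
    link="https://example.com/early-proposal",
    sponsoring_group="Example WG",
    representative="Example Lead",
    sponsor=None,
    formal_review=False,
    readiness_date=date(2027, 1, 5),
    roadmap_aligned=True,
    target_cycle="September 2027",
)
print(link_is_acceptable(draft))  # True
```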

### Review scheduling

Formal reviews take place at regular Core Maintainer meetings during the review window, which opens **6 months** before release and closes at soft freeze. Release managers build each meeting agenda from the SEP review queue in this order:

1. Proposals that are ready for formal review come before pre-reviews.
2. Within each of those two groups, roadmap-aligned proposals come first.
3. Among proposals with the same roadmap alignment, the one with the earliest readiness date comes first.

If release managers make an exception to this order, they record the reason in the queue. A proposal that is deferred only because the agenda was full keeps its readiness date. A proposal that is returned for substantive revision receives a new readiness date when it is resubmitted.
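
The three ordering rules behave like a sort on a three-part key. The sketch below uses hypothetical names and dates and ignores exceptions.

```python
from dataclasses import dataclass
from datetime import date


@dataclass(frozen=True)
class Proposal:
    """Hypothetical record with only the fields that affect ordering."""

    name: str
    formal_review: bool  # False means pre-review.
    roadmap_aligned: bool
    readiness_date: date


def agenda_order(queue: list[Proposal]) -> list[str]:
    """Return proposal names in default agenda order."""
    # False sorts before True, so negating a flag puts matching proposals first.
    ranked = sorted(
        queue,
        key=lambda p: (not p.formal_review, not p.roadmap_aligned, p.readiness_date),
    )
    return [p.name for p in ranked]


# Assumption: placeholder proposals.
queue = [
    Proposal("A", False, True, date(2027, 1, 5)),
    Proposal("B", True, False, date(2027, 1, 10)),
    Proposal("C", True, True, date(2027, 2, 1)),
    Proposal("D", True, True, date(2027, 1, 20)),
]
print(agenda_order(queue))  # ['D', 'C', 'B', 'A']
```

Proposal A has waited longest but comes last because it is a pre-review. The readiness date only breaks ties between proposals that match on the first two rules.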

### Formal review

![Formal SEP review: the agenda is published 2 weeks before the meeting, reviewers comment on the pull request during the week before the meeting, the proposal is presented at the meeting, and the acceptance vote stays open for 7 calendar days.](https://mintcdn.com/mcp/DlhTaFDK8kDED8OR/images/sep-review-timeline-light.svg?fit=max\&auto=format\&n=DlhTaFDK8kDED8OR\&q=85\&s=de19ca755b0e8ec0c6140dfd1037f4ab)

A formal review takes three weeks, from the published agenda to the end of the vote.

1. **2 weeks before the meeting:** Release managers select ready proposals with the Core Maintainers and publish the agenda and proposal links. They invite each proposal's authors and its working group lead or sponsoring Core Maintainer to the meeting.
2. **1 week before the meeting:** From this point until the meeting, reviewers leave comments on the pull request. Authors and sponsors respond and identify the questions that need discussion.
3. **At the meeting:** The author, working group lead, or sponsoring Core Maintainer presents the proposal, the remaining questions, and any implementation feedback.
4. **After the presentation:** The sponsor opens the [acceptance vote](/community/sep-guidelines#review-and-acceptance), which remains open for **7 calendar days**.
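
The steps above can be anchored to the meeting date. This minimal sketch assumes that the vote opens on the day of the meeting. The function name and the meeting date are hypothetical.

```python
from datetime import date, timedelta


def review_timeline(meeting: date) -> dict[str, date]:
    """Derive formal review dates from the meeting date (hypothetical helper)."""
    return {
        "agenda published": meeting - timedelta(weeks=2),
        "comment week starts": meeting - timedelta(weeks=1),
        "meeting": meeting,
        # Assumption: the vote opens on the meeting day.
        "vote closes": meeting + timedelta(days=7),
    }


timeline = review_timeline(date(2027, 5, 18))  # Assumption: example date.
print((timeline["vote closes"] - timeline["agenda published"]).days)  # 21
```

Two weeks of preparation plus seven days of voting gives the three-week total.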

### Inclusion in a release

A SEP reaches [Final status](/community/sep-guidelines#workflow) when its sponsor has verified all required artifacts, including the specification changes, reference implementation, and any required conformance tests. To be included in a release, a SEP must reach Final and have its pull request merged by the soft freeze date.

The release date does not move for unfinished proposals. SEPs that miss soft freeze are considered for later releases:

* Accepted SEPs keep their status unless a substantial redesign requires another review.
* Proposals awaiting a decision keep their status and return to the SEP review queue.

Inclusion in a later release depends on the proposal's readiness and that cycle's scope. Changes for future releases remain in proposal branches or pull requests until the current release is published.

A freeze applies to every change that is not yet merged when the freeze starts. An unmerged SEP must follow the freeze like any other change, even if it was already accepted or its vote was still open.
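
The inclusion rules for a SEP that targets a specification release can be sketched as a small decision function. The names and status strings are simplifications. The sketch assumes that a merge on the soft freeze date itself counts as on time.

```python
from datetime import date
from typing import Optional


def release_outcome(
    status: str,  # Assumption: "final", "accepted", or "awaiting decision".
    merged_on: Optional[date],
    soft_freeze: date,
    redesign_needs_review: bool = False,
) -> str:
    """Describe what happens to a SEP at soft freeze (hypothetical helper)."""
    # Assumption: "by the soft freeze date" includes that date.
    merged_in_time = merged_on is not None and merged_on <= soft_freeze
    if status == "final" and merged_in_time:
        return "included"
    if status == "awaiting decision":
        return "deferred: returns to the review queue"
    if status == "accepted":
        if redesign_needs_review:
            return "deferred: needs another review"
        return "deferred: keeps its status"
    return "deferred: considered for later releases"


freeze = date(2027, 7, 13)  # Assumption: example date.
print(release_outcome("final", date(2027, 7, 1), freeze))  # included
print(release_outcome("accepted", None, freeze))  # deferred: keeps its status
```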

The review window applies to all SEP types. Process and Informational SEPs take effect after acceptance and implementation, independently of specification publication. Extensions follow their [publication lifecycle](/extensions/overview#extension-lifecycle).

## SDK deadlines

SDK maintainers should begin implementation as soon as a SEP is accepted. They should report specification ambiguities to the author and sponsor while fixes can still be merged. SDK implementations are not required for a SEP to reach Final status.

[Tier 1 SDKs](/community/sdk-tiers) publish beta versions **1.5 months** before the release and stable versions before the specification is published. The beta gives client and server developers half a month to report issues before hard freeze.

These deadlines cover the features required by the tiering policy, not experimental features or extensions. SDKs in other tiers are encouraged to publish betas on the same schedule.

Beta release notes identify the target specification release, the available functionality, known gaps, and where to report feedback. SDK maintainers work with release managers to keep the public readiness summary up to date with SDK versions, conformance results, gaps, owners, and expected resolution dates.

Release managers escalate a missed beta or stable milestone to the Core Maintainers and the [SDK Working Group](/community/working-groups/sdk) and report it in the release guidance. SDK delays do not postpone the specification release or automatically change an SDK's tier.
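
A check for missed SDK milestones might look like the sketch below. The names and dates are hypothetical. It compares whole days only, so it assumes that a beta published on the deadline is on time and that a stable version must be published at least one day before the release.

```python
from dataclasses import dataclass
from datetime import date
from typing import Optional


@dataclass(frozen=True)
class SdkStatus:
    """Hypothetical record of an SDK's publication dates."""

    tier: int
    beta: Optional[date] = None  # None means not published yet.
    stable: Optional[date] = None


def missed_milestones(
    sdk: SdkStatus, beta_deadline: date, release: date, today: date
) -> list[str]:
    """List the milestones to escalate as of the given day."""
    if sdk.tier != 1:
        return []  # The deadlines apply to Tier 1 SDKs only.
    missed = []
    # Assumption: publishing on the beta deadline is on time.
    if today > beta_deadline and (sdk.beta is None or sdk.beta > beta_deadline):
        missed.append("beta")
    # Assumption: publishing on the release day is late.
    if today >= release and (sdk.stable is None or sdk.stable >= release):
        missed.append("stable")
    return missed


# Assumption: example dates.
beta_deadline, release = date(2027, 8, 13), date(2027, 9, 28)
late_beta = SdkStatus(tier=1, beta=date(2027, 8, 20), stable=date(2027, 9, 21))
print(missed_milestones(late_beta, beta_deadline, release, today=release))  # ['beta']
```

The function only reports misses. It leaves the release date and the tier unchanged, which matches the policy above.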

## Critical fixes

After hard freeze, the primary release manager coordinates each critical fix through a regular pull request. A critical fix does not need a separate SEP, a sponsor, or a meeting presentation.

1. The primary release manager confirms that the change meets the [hard-freeze criteria](#hard-freeze). The pull request documents the defect, why the fix cannot wait for the next release, the smallest change that fixes the defect, and the effect on SDKs and release artifacts.
2. The primary release manager opens a recorded vote of all eligible Core Maintainers. The vote can take place outside the review window. The primary release manager can shorten the seven-day voting period, but must notify all eligible Core Maintainers of the deadline and the reason.
3. Maintainers of the affected implementations review the change, and the change is run through the relevant regression and conformance checks. If the change alters observable protocol behavior, the conformance tests are updated to match.
4. After approval and validation, the pull request is merged. The primary release manager records the vote, decision, and validation results, notifies the affected SDK maintainers, and updates the readiness summary and release notes.
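
The conditions that precede the merge can be read as a checklist. In this sketch the field names and messages are hypothetical, and validation is assumed to mean that the regression and conformance checks pass.

```python
from dataclasses import dataclass

REQUIRED_TOPICS = {"defect", "urgency", "smallest change", "impact"}
STANDARD_VOTING_DAYS = 7


@dataclass(frozen=True)
class CriticalFix:
    """Hypothetical record of a critical fix pull request."""

    meets_criteria: bool
    documented: frozenset[str]
    voting_days: int
    deadline_and_reason_sent: bool
    approved: bool
    implementations_reviewed: bool
    checks_passed: bool  # Assumption: validation means the checks pass.
    alters_protocol_behavior: bool
    conformance_tests_updated: bool


def merge_blockers(fix: CriticalFix) -> list[str]:
    """Return the unmet conditions; an empty list means ready to merge."""
    shortened = fix.voting_days < STANDARD_VOTING_DAYS
    conditions = [
        (fix.meets_criteria, "hard-freeze criteria not confirmed"),
        (REQUIRED_TOPICS <= fix.documented, "documentation incomplete"),
        (not shortened or fix.deadline_and_reason_sent, "short vote not announced"),
        (fix.approved, "vote not passed"),
        (fix.implementations_reviewed, "implementation review missing"),
        (fix.checks_passed, "checks not passed"),
        (
            not fix.alters_protocol_behavior or fix.conformance_tests_updated,
            "conformance tests not updated",
        ),
    ]
    return [message for met, message in conditions if not met]


# Assumption: placeholder fix with a three-day vote that was never announced.
fix = CriticalFix(
    meets_criteria=True,
    documented=frozenset(REQUIRED_TOPICS),
    voting_days=3,
    deadline_and_reason_sent=False,
    approved=True,
    implementations_reviewed=True,
    checks_passed=True,
    alters_protocol_behavior=False,
    conformance_tests_updated=False,
)
print(merge_blockers(fix))  # ['short vote not announced']
```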

If a defect cannot be fixed safely before the release, the affected feature and the changes that depend on it can be removed from the release. Removal follows the same procedure and vote. The rest of the specification is released on schedule.
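
One way to estimate the extent of a removal is a breadth-first search over the dependencies between changes. This sketch assumes that indirect dependents are removed as well as direct ones. The function name, the graph format, and the change names are hypothetical.

```python
from collections import defaultdict, deque


def removal_set(feature: str, depends_on: dict[str, set[str]]) -> set[str]:
    """Return the feature and everything that depends on it (hypothetical helper)."""
    # Invert the graph so each change maps to its direct dependents.
    dependents = defaultdict(set)
    for change, requirements in depends_on.items():
        for requirement in requirements:
            dependents[requirement].add(change)

    # Assumption: indirect dependents are removed too.
    removed = {feature}
    pending = deque([feature])
    while pending:
        for change in dependents[pending.popleft()] - removed:
            removed.add(change)
            pending.append(change)
    return removed


# Assumption: placeholder changes. "c" depends on "a" through "b".
depends_on = {"a": set(), "b": {"a"}, "c": {"b"}, "d": set()}
print(sorted(removal_set("a", depends_on)))  # ['a', 'b', 'c']
```

Change `d` does not depend on `a`, so it stays in the release.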

Security-sensitive details follow the [security disclosure process](/community/policies#reporting-a-vulnerability). The decision and validation record stays in a restricted channel during an embargo and is published when disclosure permits.