# SDK Tiers
Source: https://modelcontextprotocol.io/community/sdk-tiers

What each SDK tier requires, how conformance is measured, how an SDK moves between tiers, and the issue labels SDK repositories must use.

This page defines the three SDK tiers, what each requires, how an SDK moves between them, and the issue labels SDK repositories must use. The tiers were adopted by [SEP-1730](/seps/1730), a Specification Enhancement Proposal (SEP), and changes to them go through a Process SEP. The [SDK Working Group](/community/working-groups/sdk) administers the tiers, and the [SDKs page](/docs/sdk) shows each SDK's current tier.

## Tier requirements

Tier 1 SDKs are fully supported and implement every non-experimental feature, including optional capabilities such as sampling and elicitation. Tier 2 SDKs are actively maintained and working toward full specification support. Tier 3 SDKs are experimental, partially implemented, or specialized. No tier requires experimental features or protocol extensions (such as Tasks and MCP Apps).

| Requirement | Tier 1: Fully Supported | Tier 2: Commitment to Full Support | Tier 3: Experimental |
| - | - | - | - |
| **Conformance Tests** | 100% pass rate | 80% pass rate | No minimum |
| **New Protocol Features** | Before the new spec version is released; timeline agreed per release based on feature complexity | Within 6 months | No timeline commitment |
| **Issue Triage** | Within 2 business days | Within 1 month | No requirement |
| **Critical Bug Resolution** | Within 7 days | Within 2 weeks | No requirement |
| **Stable Release** | Required with clear versioning | At least one stable release | Not required |
| **Documentation** | Comprehensive with examples for all features | Basic documentation covering core features | No minimum |
| **Dependency Policy** | Published update policy | Published update policy | Not required |
| **Roadmap** | Published roadmap | Published plan toward Tier 1 or explanation for remaining Tier 2 | Not required |

**Issue Triage** means labeling an issue and determining whether it is valid, not resolving it.

**Critical Bug** means a `P0` issue as defined under [Priority labels](#priority-only-if-actionable).

**Stable Release** means a published version explicitly marked as production-ready, for example version `1.0.0` or higher without a pre-release identifier such as `-alpha`, `-beta`, or `-rc`.

**Clear Versioning** means following idiomatic versioning patterns with a documented breaking-change policy.

**Roadmap** means a published set of concrete steps and work items tracking implementation of the required specification components (non-experimental features and optional capabilities, as scoped under [Conformance testing](#conformance-testing)).
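The version-number example in the **Stable Release** definition can be checked mechanically. The following is a minimal sketch, assuming the SDK uses Semantic Versioning strings (`MAJOR.MINOR.PATCH`); the name `looks_stable` is hypothetical and not part of any MCP tooling.

```python
import re

# Assumption: versions follow Semantic Versioning (MAJOR.MINOR.PATCH).
SEMVER = re.compile(
    r"(?P<major>\d+)\.(?P<minor>\d+)\.(?P<patch>\d+)"
    r"(?:-(?P<pre>[0-9A-Za-z.-]+))?"  # optional pre-release part, e.g. -rc.1
    r"(?:\+[0-9A-Za-z.-]+)?"          # optional build metadata, ignored
)


def looks_stable(version: str) -> bool:
    """Hypothetical helper: True for 1.0.0 or higher with no pre-release identifier."""
    match = SEMVER.fullmatch(version)
    if match is None:
        return False  # not a SemVer string, so this check cannot vouch for it
    return int(match["major"]) >= 1 and match["pre"] is None


print(looks_stable("1.0.0"))       # True
print(looks_stable("2.1.0-rc.1"))  # False
print(looks_stable("0.9.4"))       # False
```

Ecosystems with other version syntaxes would need a different pattern, since the requirement is that the release be explicitly marked as production-ready.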

## Conformance testing

Conformance is measured with the [conformance test suite](https://github.com/modelcontextprotocol/conformance). Each official SDK runs the suite against its default branch and publishes the results.

The pass rates in the tier requirements table are calculated against applicable required tests only:

* Include only tests for the specification version the SDK targets
* Exclude tests marked as pending or skipped
* Exclude tests for experimental features
* Exclude legacy backward-compatibility tests (unless the SDK claims legacy support)
* Exclude tests labeled `disputed` in the conformance repository, until the dispute is resolved
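These filters amount to shrinking the denominator before dividing. The following is a minimal sketch under an assumed result format: `CheckResult`, its fields, `pass_rate`, and the sample data are hypothetical and do not describe the conformance suite's actual output.

```python
from dataclasses import dataclass


@dataclass(frozen=True)
class CheckResult:
    """Hypothetical record for one conformance test run."""
    spec_version: str
    status: str  # assumed values: "passed", "failed", "pending", "skipped"
    experimental: bool = False
    legacy: bool = False
    disputed: bool = False


def pass_rate(results, target_version, claims_legacy=False):
    """Fraction of applicable required tests that passed."""
    applicable = [
        r for r in results
        if r.spec_version == target_version
        and r.status not in ("pending", "skipped")
        and not r.experimental
        and not r.disputed
        and (claims_legacy or not r.legacy)  # legacy counts only if claimed
    ]
    if not applicable:
        raise ValueError("no applicable tests")
    passed = sum(r.status == "passed" for r in applicable)
    return passed / len(applicable)


# Illustrative data with placeholder version names.
results = [CheckResult("spec-new", "passed")] * 4 + [
    CheckResult("spec-new", "failed"),
    CheckResult("spec-new", "skipped"),
    CheckResult("spec-new", "failed", experimental=True),
    CheckResult("spec-new", "failed", disputed=True),
    CheckResult("spec-new", "failed", legacy=True),
    CheckResult("spec-old", "failed"),
]
print(pass_rate(results, "spec-new"))  # 0.8 (4 of 5 applicable tests)
```

With `claims_legacy=True`, the failing legacy test joins the denominator and the same data yields 4 of 6, below the Tier 2 threshold.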

Sustained test failures are handled under [Tier relegation](#tier-relegation).

## Tier advancement

To request a higher tier, an SDK's maintainers:

1. Self-assess the SDK against the [tier requirements](#tier-requirements).
2. Open an issue in the [modelcontextprotocol/modelcontextprotocol](https://github.com/modelcontextprotocol/modelcontextprotocol) repository with the supporting evidence.
3. Pass the conformance threshold for the requested tier on the latest stable release.
4. Obtain approval from the SDK Working Group.

The SDK Working Group makes the final tier assignment and records the decision and rationale as set out in its [charter](/community/working-groups/sdk).
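The self-assessment step can be partly scripted for the rows of the requirements table that reduce to a number or a yes/no answer. The following is a minimal sketch, assuming response times are taken as worst-case values and a month is 30 calendar days; `SelfAssessment` and `candidate_tier` are hypothetical names.

```python
from dataclasses import dataclass


@dataclass(frozen=True)
class SelfAssessment:
    """Hypothetical summary of the measurable tier requirements."""
    pass_rate: float           # 0.0 to 1.0, applicable tests only
    triage_business_days: int  # assumption: worst observed case
    triage_calendar_days: int  # assumption: worst observed case
    p0_resolution_days: int    # assumption: worst observed case
    stable_release: bool
    clear_versioning: bool
    dependency_policy: bool
    roadmap: bool
    tier2_plan: bool           # plan toward Tier 1, or reason for staying in Tier 2


def candidate_tier(a: SelfAssessment) -> int:
    """Highest tier whose measurable requirements are met."""
    # Both upper tiers need a stable release and a dependency policy.
    if not (a.stable_release and a.dependency_policy):
        return 3
    if (a.pass_rate >= 1.0 and a.triage_business_days <= 2
            and a.p0_resolution_days <= 7 and a.clear_versioning and a.roadmap):
        return 1
    # Assumption: one month is treated as 30 calendar days.
    if (a.pass_rate >= 0.8 and a.triage_calendar_days <= 30
            and a.p0_resolution_days <= 14 and a.tier2_plan):
        return 2
    return 3


sdk = SelfAssessment(
    pass_rate=0.92, triage_business_days=4, triage_calendar_days=6,
    p0_resolution_days=10, stable_release=True, clear_versioning=True,
    dependency_policy=True, roadmap=True, tier2_plan=True,
)
print(candidate_tier(sdk))  # 2
```

Documentation quality and the timing of new protocol features are left out because they call for judgment, so the result is at most an input to the request.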

## Tier relegation

An SDK may be moved to a lower tier if existing conformance tests on its latest stable release fail continuously for four weeks:

* **Tier 1 to Tier 2**: any conformance test fails.
* **Tier 2 to Tier 3**: more than 20% of conformance tests fail.

An SDK may also be relegated if issues remain unaddressed for two months.

The SDK Working Group may likewise relegate a Tier 1 SDK that consistently fails to surface specification deprecations as required by [Tier 1 SDK Obligations](/community/feature-lifecycle#tier-1-sdk-obligations). The group decides each relegation and records it with its rationale.
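The conformance-based trigger combines a per-tier threshold with a four-week window. The following is a minimal sketch, assuming "continuously" means every recorded run in an unbroken streak spanning at least four weeks is over the threshold; the `(date, failed, total)` run format and both function names are hypothetical.

```python
from datetime import date, timedelta


def over_threshold(tier: int, failed: int, total: int) -> bool:
    """Hypothetical helper: does one run meet the relegation condition?"""
    if tier == 1:
        return failed > 0          # any failing test
    if tier == 2:
        return failed * 5 > total  # more than 20%, in integer arithmetic
    return False                   # Tier 3 has no lower tier


def relegation_candidate(tier: int, runs) -> bool:
    """runs: (date, failed, total) tuples for the latest stable release."""
    streak_start = None
    last_day = None
    for day, failed, total in sorted(runs):
        last_day = day
        if not over_threshold(tier, failed, total):
            streak_start = None    # assumption: one good run resets the clock
        elif streak_start is None:
            streak_start = day
    if streak_start is None:
        return False
    return last_day - streak_start >= timedelta(weeks=4)


# Illustrative data: five weekly runs, each with 1 of 50 tests failing.
start = date(2025, 1, 6)
runs = [(start + timedelta(weeks=w), 1, 50) for w in range(5)]
print(relegation_candidate(1, runs))  # True
print(relegation_candidate(2, runs))  # False
```

A `True` result only flags the SDK for review, since relegation itself is the Working Group's decision.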

## Issue triage labels

SDK repositories must use the labels below. Two tier metrics are computed from them: triage response time (issue creation to first label) and critical bug resolution time (`P0` label to close).
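Both metrics are differences between two timestamps in an issue's history. The following is a minimal sketch, assuming label events are available as `(timestamp, label)` pairs and that business days are Monday to Friday with no holidays; the function names and sample dates are hypothetical.

```python
from datetime import date, datetime, timedelta


def triage_response_time(created_at, label_events):
    """Issue creation to first label, or None if the issue is unlabeled."""
    if not label_events:
        return None
    return min(ts for ts, _ in label_events) - created_at


def critical_resolution_time(label_events, closed_at):
    """P0 label to close, or None if the issue is not P0 or is still open."""
    p0_times = [ts for ts, label in label_events if label == "P0"]
    if not p0_times or closed_at is None:
        return None
    return closed_at - min(p0_times)  # assumption: earliest P0 label counts


def business_days(start: date, end: date) -> int:
    """Weekdays after start, up to and including end (holidays ignored)."""
    days = (start + timedelta(days=n) for n in range(1, (end - start).days + 1))
    return sum(d.weekday() < 5 for d in days)


created = datetime(2025, 1, 3, 9)  # a Friday
events = [(datetime(2025, 1, 7, 9), "bug"), (datetime(2025, 1, 8, 10), "P0")]
closed = datetime(2025, 1, 13, 10)

print(triage_response_time(created, events))              # 4 days, 0:00:00
print(business_days(created.date(), date(2025, 1, 7)))    # 2
print(critical_resolution_time(events, closed))           # 5 days, 0:00:00
```

In this sample, four calendar days span a weekend, so triage still lands within the two business days that Tier 1 allows.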

### Type (pick one)

| Label | Description |
| - | - |
| `bug` | Something isn't working |
| `enhancement` | Request for a new feature |
| `question` | Further information requested |

Repositories using [GitHub's native issue types](https://docs.github.com/en/issues/tracking-your-work-with-issues/using-issues/managing-issue-types-in-an-organization) satisfy this requirement without type labels.

### Status (pick one)

Use these exact label names in every repository.

| Label | Description |
| - | - |
| `needs confirmation` | Unclear if still relevant |
| `needs repro` | Insufficient information to reproduce |
| `ready for work` | Has enough information to start |
| `good first issue` | Good for newcomers |
| `help wanted` | Contributions welcome from those familiar with the codebase |
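The type and status rules lend themselves to a small lint over an issue's labels. The following is a minimal sketch, assuming "pick one" means exactly one label per group; `label_problems` and its `has_native_type` flag are hypothetical.

```python
TYPE_LABELS = {"bug", "enhancement", "question"}
STATUS_LABELS = {
    "needs confirmation", "needs repro", "ready for work",
    "good first issue", "help wanted",
}


def label_problems(labels, has_native_type=False):
    """Hypothetical check: list the ways an issue's labels break the scheme."""
    labels = set(labels)
    problems = []
    # A native GitHub issue type satisfies the type requirement on its own.
    if not has_native_type and len(labels & TYPE_LABELS) != 1:
        problems.append("type")
    # Assumption: exactly one status label, matched by its exact name.
    if len(labels & STATUS_LABELS) != 1:
        problems.append("status")
    return problems


print(label_problems(["bug", "needs repro"]))                    # []
print(label_problems(["bug", "needs-repro"]))                    # ['status']
print(label_problems(["ready for work"], has_native_type=True))  # []
```

The second call fails because `needs-repro` is not the exact label name.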

### Priority (only if actionable)

| Label | Description |
| - | - |
| `P0` | Critical: core functionality failures or high-severity security vulnerabilities |
| `P1` | Significant bug affecting many users |
| `P2` | Moderate issues, valuable feature requests |
| `P3` | Nice-to-haves, rare edge cases |

A `P0` issue is either:

* A security vulnerability with a CVSS score of 7.0 or higher (High or Critical severity)
* A core functionality failure that prevents basic MCP operations: connection establishment, message exchange, or use of the core primitives (tools, resources, prompts)
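Meeting either condition is enough for `P0`. The following is a minimal sketch, assuming a triager has already recorded the CVSS score (if any) and which operations the issue blocks; `is_p0` and the operation names are hypothetical.

```python
from typing import Iterable, Optional

# Hypothetical identifiers for the basic MCP operations.
CORE_OPERATIONS = {
    "connection", "message_exchange", "tools", "resources", "prompts",
}


def is_p0(cvss: Optional[float] = None, blocked: Iterable[str] = ()) -> bool:
    """True if the issue is a severe vulnerability or blocks a core operation."""
    severe_vulnerability = cvss is not None and cvss >= 7.0
    core_failure = bool(CORE_OPERATIONS & set(blocked))
    return severe_vulnerability or core_failure


print(is_p0(cvss=7.0))                # True
print(is_p0(cvss=6.9))                # False
print(is_p0(blocked=["connection"]))  # True
```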