# SEP Guidelines
Source: https://modelcontextprotocol.io/community/sep-guidelines

When a Specification Enhancement Proposal is required and the procedure a proposal follows from pull request to Final.

A Specification Enhancement Proposal (SEP) is a design document that specifies a feature or process and explains its rationale. Its author is responsible for building consensus and recording dissenting opinions.

Changes to the SEP process require a Process SEP.

## When you need a SEP

Write a SEP for:

* A new, changed or removed protocol feature or method (a new RPC method such as `tools/execute`, a new capability negotiation field, a change to a transport)
* Any change that is not backward compatible
* A change to message formats or schema structure
* An interoperability convention supported outside the core specification
* A governance or process change
* Anything controversial or with several plausible designs, such as a change to how authorization works

Bug fixes, clarifications, editorial changes, new examples for existing features, schema fixes that do not change behavior, and tests go in an ordinary pull request. Amendments to the governance document itself follow the [amendment procedure](/community/governance#amendments), not this process. If unsure, ask in [Discord](/community/communication#discord) first.

## SEP types

* Standards Track: a new protocol feature or implementation, or an interoperability standard supported outside the core specification.
* Informational: a design issue or guidance for the community, with no new feature.
* Process: a process surrounding MCP, or a change to one.
* Extensions Track: a protocol extension. It receives the same review and acceptance as Standards Track. An accepted Extensions Track SEP moves the extension to Beta, and a second one moves it to Stable (see [Extension Lifecycle](/extensions/overview#extension-lifecycle) for the stages).

## Before you write

A SEP needs sponsorship from a working group or the Core Maintainer group before formal review (see [Sponsors](#sponsors)). Most proposals start with a working group.

To get a working group's sponsorship:

1. Check whether the idea fits the current focus on the [roadmap](/development/roadmap). SEPs outside its priority areas face a longer queue and a higher bar (see [SEP Prioritization](/development/roadmap#sep-prioritization)).
2. Bring the idea to the working group that covers the area, in its Discord channel or at a meeting (see [Joining a group](/community/working-interest-groups#joining-a-group)). An interest group can help frame the problem first, but the sponsorship comes from a working group.
3. Reach [consensus](/community/working-interest-groups#making-decisions) in the working group, then draft a SEP that the group wants to [sponsor](#sponsors). Read the [design principles](/community/design-principles), try the idea as an [extension](/extensions/overview) first where its shape allows, and build a prototype that meets the [Prototype Requirements](#prototype-requirements).
4. The working group brings the SEP to the Core Maintainers for review through the [Workflow](#workflow).

If an interest group covers the area and no working group does, the interest group can start a working group for the idea through the [forming a group](/community/working-interest-groups#forming-a-group) process, and that working group sponsors the SEP. This is the normal path for areas an interest group owns. If neither kind of group covers the area, propose a new working group through the same process. A thread in `#general` on Discord can help you find people to join it.

## Workflow

```mermaid
flowchart TD
    Idea["Idea"]
    DraftPR["Draft pull request<br/>(not yet in the SEP process)"]
    Draft["draft status<br/>(pull request ready for review)"]
    Dormant["dormant"]
    Withdrawn["withdrawn"]
    InReview["in-review"]
    Decision{"Core Maintainers decide"}
    Accepted["accepted"]
    Rejected["rejected"]
    Final["final"]
    Superseded["superseded"]

    Idea -->|"Developed in the open,<br/>no sponsor yet"| DraftPR
    Idea -->|"Working group or Core Maintainers<br/>agree to sponsor"| Draft
    DraftPR -->|"Working group or Core Maintainers<br/>agree to sponsor"| Draft
    DraftPR -->|"180 days without a sponsor"| Dormant
    Dormant -->|"Sponsor found, PR reopened"| Draft
    Draft --> Withdrawn
    Draft -->|"Sponsor sets in-review"| InReview
    InReview --> Decision
    Decision --> Accepted
    Decision --> Rejected
    Decision -->|"Returned with feedback"| Draft
    Accepted -->|"Specification text, reference implementation<br/>and conformance test complete"| Final
    Final -->|"Replaced by a newer SEP"| Superseded
```

1. Copy [`seps/TEMPLATE.md`](https://github.com/modelcontextprotocol/modelcontextprotocol/blob/main/seps/TEMPLATE.md) to `seps/0000-<slug>.md` and fill it in.
2. Open a pull request against the [specification repository](https://github.com/modelcontextprotocol/modelcontextprotocol), titled `sep: <description>` as in `sep: propose task cancellation`, following the [pull request title guidelines](https://github.com/modelcontextprotocol/modelcontextprotocol/blob/main/CONTRIBUTING.md#pull-request-titles). Authors who are not members of the `modelcontextprotocol` GitHub organization ask the working group's leads or the [sponsor](#sponsors) to open the pull request and name them as the author.
3. The SEP number is the PR number. Rename the file (PR #1850 becomes `seps/1850-<slug>.md`), update the header, and run `npm run generate:seps`; otherwise the `check:seps` CI job fails. Rename the pull request to `sep(SEP-1850): <description>`. A follow-up commit is enough, and no amend or force-push is needed. Later pull requests about this SEP keep `SEP-1850` as their scope and link to it in the description.
4. Until a working group or the Core Maintainers agree to sponsor the SEP, it stays a draft pull request. A draft pull request is for developing a proposal in the open. It is not yet in the SEP process, the `Status` header in the SEP stays unset, and the `wg-support-needed` label marks it.
5. Once a group has agreed to [sponsor](#sponsors) the SEP, the pull request is marked ready for review. The `Sponsor` header names the person who acts on the sponsoring group's behalf, and that person sets the status to `draft`. Review takes place in PR comments.
6. When the SEP is ready, the sponsor verifies that the sponsorship decision and prior discussion are linked in the pull request description, then sets `in-review`. The WG Lead or sponsoring Core Maintainer submits it to the [SEP review queue](https://voting.modelcontextprotocol.io/p/seps). Release managers schedule reviews during the [release cycle's review window](/community/release-cycle#milestones). The author and sponsor may present the proposal.
7. Core Maintainers decide under [Review and acceptance](#review-and-acceptance). The sponsor records the outcome, `accepted` or `rejected`, on the PR and in the SEP header.
8. For an accepted SEP, the following artifacts are completed. SDK implementations are not required for Final.
   * The author adds to the same PR: the specification prose, the `schema.ts` changes with regenerated output (see [CONTRIBUTING.md](https://github.com/modelcontextprotocol/modelcontextprotocol/blob/main/CONTRIBUTING.md#schema-changes)), a changelog entry, and any required documentation edits (for a deprecation, the four edits under [Deprecating a Feature](/community/feature-lifecycle#deprecating-a-feature)).
   * The reference implementation is completed where it lives: an SDK branch, a fork or a standalone repository (see [Prototype Requirements](#prototype-requirements)).
   * For a Standards Track SEP with observable protocol behavior, the conformance scenario and `sep-NNNN.yaml` are merged (see [Conformance Test Requirement](#conformance-test-requirement)).
9. The sponsor verifies these artifacts and sets `final`. The PR is then merged.
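
The file and title naming in steps 1 to 3 can be sketched as two small helpers. This is a minimal illustration, not repository tooling: the function names and the example slug are placeholders.

```python
from typing import Optional


def sep_filename(slug: str, pr_number: Optional[int] = None) -> str:
    """Hypothetical helper: path of the SEP file before and after numbering."""
    # Before the PR exists, the placeholder number is 0000.
    number = str(pr_number) if pr_number is not None else "0000"
    return f"seps/{number}-{slug}.md"


def sep_pr_title(description: str, pr_number: Optional[int] = None) -> str:
    """Hypothetical helper: pull request title before and after numbering."""
    if pr_number is None:
        return f"sep: {description}"
    # Once numbered, the SEP number becomes the title's scope.
    return f"sep(SEP-{pr_number}): {description}"


print(sep_filename("task-cancellation", 1850))  # seps/1850-task-cancellation.md
print(sep_pr_title("propose task cancellation", 1850))  # sep(SEP-1850): propose task cancellation
```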

The `Status` field takes eight values, also defined on the [SEP index](/seps):

| Status | Meaning | Set by |
| - | - | - |
| `draft` | Has a sponsor, pull request ready for review, under informal review in PR comments | Sponsor |
| `in-review` | In the SEP review queue or on the Core Maintainer agenda for formal review | Sponsor |
| `accepted` | Approved, awaiting specification text, reference implementation and conformance | Sponsor, after the Core Maintainer decision |
| `rejected` | Declined by Core Maintainers | Sponsor, after the Core Maintainer decision |
| `withdrawn` | Withdrawn by the author | Author or sponsor |
| `final` | All artifacts complete and the PR merged | Sponsor |
| `superseded` | Replaced by a newer SEP | Sponsor |
| `dormant` | No sponsor after 180 days, PR closed, may be revived | Core Maintainers |

A SEP that has no sponsor after 180 days is marked `dormant` and its PR is closed. Dormant is not rejected: a dormant SEP is revived by finding a sponsor and reopening the PR, which returns it to `draft`.
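
Read together, the diagram, the table and the dormancy rule form a small state machine. The sketch below encodes only the edges drawn in the diagram, so it does not model resubmitting a rejected SEP. The function and role names are hypothetical.

```python
from typing import Optional

# Edges from the workflow diagram. None is the unset Status of a draft pull request.
TRANSITIONS: dict[Optional[str], set[str]] = {
    None: {"draft", "dormant"},
    "dormant": {"draft"},
    "draft": {"in-review", "withdrawn"},
    "in-review": {"accepted", "rejected", "draft"},
    "accepted": {"final"},
    "final": {"superseded"},
}

# Exceptions from the "Set by" column; the sponsor sets every other status.
# The role strings are hypothetical labels.
SET_BY = {
    "withdrawn": {"author", "sponsor"},
    "dormant": {"core-maintainers"},
}


def can_set(current: Optional[str], new: str, role: str) -> bool:
    """True if the edge exists and the role may set the new status."""
    edge_exists = new in TRANSITIONS.get(current, set())
    return edge_exists and role in SET_BY.get(new, {"sponsor"})


def should_go_dormant(days_without_sponsor: int) -> bool:
    return days_without_sponsor >= 180
```

Under this model, `can_set("draft", "accepted", "sponsor")` is false because every acceptance passes through `in-review`.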

## Sponsors

A working group sponsors a SEP. The Core Maintainers can also sponsor one. Both paths lead to the same review and the same acceptance requirements.

* Working group sponsorship: the working group whose scope the SEP falls in approves it through its [decision-making process](/community/working-interest-groups#making-decisions). [Before you write](#before-you-write) covers how a working group comes to sponsor a SEP.
* Core Maintainer sponsorship: the Core Maintainers agree to sponsor the SEP and designate a Core Maintainer to represent them. No separate working group approval is required, but the designated Core Maintainer consults the relevant working groups. This path is the exception: Core Maintainers generally do not sponsor SEPs, and when they do, the proposal usually comes from the Core Maintainers directly.

The `Sponsor` header names the Maintainer or Core Maintainer who acts on the sponsoring group's behalf, as in `Name (@handle), on behalf of the Transports Working Group` or `Name (@handle), on behalf of the Core Maintainers`. A qualified WG Lead may fill this role for a working group. For the Core Maintainers, the designated Core Maintainer does. The rest of this page calls this person the sponsor.
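
As a rough check of that header format, a pattern like the following accepts both example forms. The function name and the allowed handle characters are assumptions, and this is not the repository's own validation.

```python
import re

# Assumption: handles contain only letters, digits and hyphens.
SPONSOR_RE = re.compile(
    r"(?P<name>.+?) \(@(?P<handle>[A-Za-z0-9-]+)\), "
    r"on behalf of the (?P<group>.+ Working Group|Core Maintainers)"
)


def parse_sponsor(value: str) -> dict[str, str]:
    """Hypothetical helper: split a Sponsor header into name, handle and group."""
    match = SPONSOR_RE.fullmatch(value.strip())
    if match is None:
        raise ValueError(f"unrecognized Sponsor header: {value!r}")
    return match.groupdict()
```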

The sponsor is responsible for the SEP's status and labels and for tracking its implementation. The sponsor reviews the proposal and requests changes, presents it with the author, brings it to the Core Maintainers for review, verifies the Final artifacts, and makes the status changes in the [Workflow](#workflow), except `dormant`, which the Core Maintainers set. A status change covers both the `Status` field in the SEP file, which is canonical, and the matching PR label, which is for filtering. A sponsor without write access to the branch sets the field through the author. Apart from that case and setting `withdrawn`, authors do not edit `Status` or labels themselves. They ask their sponsor.

The sponsoring group, the sponsor and the author are responsible for moving the SEP forward. When the author cannot open pull requests on the repository, one of the working group's leads or the sponsor opens the pull request and names the author. The SEP is numbered from that pull request as usual.

A WG Lead may also triage and close in-scope SEPs under [Leadership](/community/working-interest-groups#leadership), subject to appeal to Core Maintainers.

## Prototype Requirements

A SEP needs a working prototype before it can be accepted: an implementation in an official SDK as a branch or fork, a standalone proof of concept of the key mechanics, integration tests that exercise the proposed behavior, or a reference server or client. The prototype should:

* Show that the core functionality works as described and that the API design is practical and ergonomic
* Surface edge cases and implementation problems
* Be runnable by reviewers from included setup instructions

Pseudocode alone, or a design document without code, is not sufficient. Production quality is not required.

## Review and acceptance

Core Maintainers review `in-review` SEPs during the [release cycle's review window](/community/release-cycle#milestones), from **6 months** before release until the soft freeze date. Release managers publish the agenda and proposal links **2 weeks** before each meeting. Review considers the working prototype, benefit to the MCP ecosystem, community support and consensus, and fit with the [roadmap](/development/roadmap) and [design principles](/community/design-principles).
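
The two dates in that paragraph can be worked out as in this sketch. The function names are hypothetical, and it assumes calendar months, clamping to the last day of a shorter month, and a window that excludes the soft freeze date itself. The published release cycle milestones are the authoritative dates.

```python
import calendar
from datetime import date, timedelta


def months_before(day: date, months: int) -> date:
    """Step back whole calendar months, clamping to the target month's last day."""
    year, month_index = divmod(day.year * 12 + day.month - 1 - months, 12)
    month = month_index + 1
    last_day = calendar.monthrange(year, month)[1]
    return date(year, month, min(day.day, last_day))


def in_review_window(day: date, release: date, soft_freeze: date) -> bool:
    # Assumption: the soft freeze date itself is outside the window.
    return months_before(release, 6) <= day < soft_freeze


def agenda_deadline(meeting: date) -> date:
    """The agenda and proposal links are due two weeks before the meeting."""
    return meeting - timedelta(weeks=2)
```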

Release managers [order the SEP review queue](/community/release-cycle#review-scheduling) by roadmap alignment and then by the date each proposal became ready for review.
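
That ordering is a two-key sort. A minimal sketch, assuming roadmap alignment is a yes-or-no flag and that earlier ready dates go first; the class, its fields and the function name are hypothetical.

```python
from dataclasses import dataclass
from datetime import date


@dataclass(frozen=True)
class QueuedSep:
    number: int
    roadmap_aligned: bool  # Assumption: alignment is modeled as a boolean.
    ready_on: date


def order_queue(queue: list[QueuedSep]) -> list[QueuedSep]:
    # False sorts before True, so aligned SEPs come first; ties go to the earliest date.
    return sorted(queue, key=lambda sep: (not sep.roadmap_aligned, sep.ready_on))
```

In this model an aligned SEP precedes an unaligned one even when the unaligned one has waited longer.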

After the presentation, the sponsor opens a recorded seven-calendar-day vote and links the record from the SEP PR. Acceptance requires more than half of the Core Maintainers to vote in favor. The vote stays open for all seven days and must conclude before the soft freeze date.

The sponsor records the tally, decision, rationale, and follow-up on the PR and in the SEP review queue. If more than half of the Core Maintainers vote against a SEP, it is marked `rejected` and does not move forward in its current form. The author can revise the proposal based on the feedback and resubmit it for review. A proposal that reaches neither threshold returns to `draft` for revision or later review.

All current Core Maintainers, including Lead Maintainers, are eligible to vote. Emeritus members are not. The voting record lists the eligible voters and the revision being voted on. Abstentions and absences do not count as votes in favor, and a majority of the maintainers attending a meeting is not sufficient on its own.
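
The thresholds above can be sketched as a tally over the list of eligible voters rather than over the ballots cast. The function name, the ballot strings and the voter names are hypothetical.

```python
def vote_outcome(eligible: set[str], ballots: dict[str, str]) -> str:
    """Return the resulting status. Assumed ballot values: "for", "against", "abstain"."""
    # Ballots from anyone outside the eligible list are ignored.
    counted = [choice for voter, choice in ballots.items() if voter in eligible]
    # The denominator is every eligible voter, so abstentions and absences still count in it.
    if 2 * counted.count("for") > len(eligible):
        return "accepted"
    if 2 * counted.count("against") > len(eligible):
        return "rejected"
    return "draft"


# Hypothetical electorate of eight, of whom five vote.
voters = set("abcdefgh")
cast = {"a": "for", "b": "for", "c": "for", "d": "for", "e": "against"}
print(vote_outcome(voters, cast))  # draft
```

Four of the five ballots are in favor, but four of eight eligible voters is exactly half, so neither threshold is reached.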

If the proposal changes materially during the vote, it returns to review, and votes cast for the earlier revision do not carry over. A vote that cannot conclude before the review window closes is deferred to the next window.
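
Both rules reduce to simple checks, sketched here with hypothetical names. It assumes a vote concludes seven days after the date it opens and that each ballot records the revision it was cast on.

```python
from datetime import date, timedelta

VOTE_LENGTH = timedelta(days=7)


def must_defer(opened: date, soft_freeze: date) -> bool:
    # Assumption: the vote concludes seven days after its opening date.
    concludes = opened + VOTE_LENGTH
    # The vote has to conclude strictly before the soft freeze date.
    return concludes >= soft_freeze


def ballots_for_revision(
    ballots: list[tuple[str, str, str]], revision: str
) -> dict[str, str]:
    """Keep only (voter, revision, choice) ballots cast on the revision under vote."""
    return {voter: choice for voter, rev, choice in ballots if rev == revision}
```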

Lead Maintainers keep their [existing authority](/community/governance#roles). A proposal that amends governance also has to meet the stricter requirements of the [governance amendment procedure](/community/governance#amendments).

## Conformance Test Requirement

A Standards Track SEP that introduces or modifies observable protocol behavior cannot reach `final` until the [conformance repository](https://github.com/modelcontextprotocol/conformance) has:

* A scenario tagged with the SEP number, targeting the repository's draft spec-version tag.
* A traceability file, `sep-NNNN.yaml`, mapping every MUST, MUST NOT, SHOULD and SHOULD NOT in the SEP's Specification section to a check ID or to a documented exclusion, with a tracking issue where the exclusion is a framework gap.
* A passing run of the scenario against the SEP's reference implementation.

Process SEPs, Informational SEPs, and Standards Track SEPs with no observable protocol behavior (documentation clarifications, schema annotations that do not change validation, implementation-hardening recommendations) are exempt.

Anyone may write the scenario: the SEP author, an SDK maintainer, or any other contributor. The sponsor confirms that it exists and that `sep-NNNN.yaml` covers every normative statement, and the conformance repository's maintainers review the scenario PR for technical correctness. Writing the scenario before Core Maintainer review is encouraged, not required. [SEP-2484](/seps/2484) defines the traceability format and the dispute process.
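
The sponsor's coverage check can be approximated as follows. The function names and the naive sentence splitting are assumptions made for illustration.

```python
import re

# Matching MUST and SHOULD also catches MUST NOT and SHOULD NOT.
# SEP-2484 also counts the RFC 2119 equivalents SHALL, REQUIRED and RECOMMENDED.
NORMATIVE = re.compile(r"\b(MUST|SHOULD|SHALL|REQUIRED|RECOMMENDED)\b")


def normative_statements(specification: str) -> list[str]:
    # Assumption: a sentence ends at ., ! or ? followed by whitespace.
    sentences = re.split(r"(?<=[.!?])\s+", specification.strip())
    return [s for s in sentences if NORMATIVE.search(s)]


def coverage_problems(statements: list[str], entries: dict[str, dict]) -> list[str]:
    """List statements lacking a valid mapping."""
    problems = []
    for statement in statements:
        entry = entries.get(statement, {})
        if entry.get("check"):
            continue  # Mapped to a check ID.
        if not entry.get("excluded"):
            problems.append(f"unmapped: {statement}")
    return problems
```

An empty result means only that every detected statement has an entry. Whether each check is technically correct remains a question for the scenario review.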

## After the decision

A rejected SEP may be revised against the recorded feedback and resubmitted, or answered with a competing SEP.

Before Final, raise problems on the SEP's PR. A Final SEP is a frozen record of the design as accepted. Where the specification has since diverged, the specification governs: report problems as issues against it, not as edits to the SEP.

A SEP is withdrawn at the author's request. The author or the sponsor sets `withdrawn`. A SEP that replaces an earlier one carries a `Supersedes:` line in its header, and the earlier SEP is set to `superseded`.

Ownership of a SEP may pass to a new author when the original author no longer has time for it or cannot be reached. The original author stays on as co-author if they wish. Disagreement with the author's direction is not grounds for transfer. Write a competing SEP instead.

## Template and tooling

SEP files live in [`seps/`](https://github.com/modelcontextprotocol/modelcontextprotocol/tree/main/seps), and each file's git history is the record of the proposal. [`seps/TEMPLATE.md`](https://github.com/modelcontextprotocol/modelcontextprotocol/blob/main/seps/TEMPLATE.md) gives the structure: a preamble, then Abstract, Motivation, Specification, Rationale, Backward Compatibility, Security Implications and Reference Implementation.

* Abstract: about 200 words.
* Motivation: insufficient Motivation is by itself grounds for rejection.
* Specification: must be detailed enough for independent, interoperable implementations.
* Rationale: records the alternatives considered, the objections raised and the evidence of consensus.
* Backward Compatibility: mandatory whenever the SEP introduces an incompatibility, and states its severity and the migration path.
* Security Implications: stated explicitly, including when there are none.
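
An author could check a draft against that structure with something like the sketch below. It is separate from the repository's tooling, the function name is hypothetical, and it assumes each section is a level-two Markdown heading named exactly as in the template.

```python
import re

SECTIONS = [
    "Abstract",
    "Motivation",
    "Specification",
    "Rationale",
    "Backward Compatibility",
    "Security Implications",
    "Reference Implementation",
]


def missing_sections(markdown: str, incompatible: bool) -> list[str]:
    """Hypothetical helper: list required sections absent from a SEP draft."""
    # Assumption: sections are level-two headings.
    headings = re.findall(r"^## (.+)$", markdown, flags=re.MULTILINE)
    found = {heading.strip() for heading in headings}
    # Backward Compatibility is treated as required only for incompatible changes.
    required = [s for s in SECTIONS if incompatible or s != "Backward Compatibility"]
    return [s for s in required if s not in found]
```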

`npm run generate:seps` renders the files into `docs/seps/`, and `npm run check:seps` verifies that the rendered pages are current. For a worked example, see [SEP-2567](/seps/2567), a recent Final Standards Track SEP.