# Working Groups and Interest Groups
Source: https://modelcontextprotocol.io/community/working-interest-groups

The MCP project's working groups and interest groups, how to join or start one, and the operating rules every group follows.

This page lists the project's working groups and interest groups, explains how to join or start one, and sets the operating rules every group follows. The rules were adopted by [SEP-2149](/seps/2149), a Specification Enhancement Proposal (SEP). A group's charter cannot override them, and changing them requires a Process SEP. You do not need to be a member of a group to take part in its work, and you may take part in as many groups as your time allows. A [SEP](/community/sep-guidelines), however, needs [prior discussion](/community/sep-guidelines#before-you-write) with the relevant working group, and that group's agreement to sponsor it, before the pull request is [marked ready for review](/community/sep-guidelines#workflow).

## Working groups and interest groups

| | Working group | Interest group |
| - | - | - |
| Purpose | Build a concrete solution | Identify and discuss a problem |
| Output | SEPs, reference implementations, or stewardship of an endorsed project such as the Inspector, the Registry or an SDK | Problem statements, use cases, recommendations, and input to working groups and SEPs |
| Decisions | Binding within scope: lazy consensus, then vote, then escalation | Non-binding, by rough consensus |
| Led by | Leads | Facilitators |
| Duration | Until its deliverables are complete | Ongoing while the topic is relevant |
| Example | [Transports](/community/working-groups/transports) | [Security](/community/interest-groups/security) |

Usually an interest group frames a problem and a working group solves it. The working group may already exist, or the interest group may start a new one through the [forming a group](#forming-a-group) process. Either way, the working group sponsors any resulting SEP.

## Current groups

Working groups:

* [MCP Apps](/community/working-groups/apps)
* [Core Primitives](/community/working-groups/core-primitives)
* [File Uploads](/community/working-groups/file-uploads)
* [Filesystems](/community/working-groups/filesystems)
* [Governance](/community/working-groups/governance)
* [Infrastructure](/community/working-groups/infrastructure)
* [Inspector V2](/community/working-groups/inspector-v2)
* [Interceptors](/community/working-groups/interceptors)
* [Progressive Disclosure](/community/working-groups/progressive-disclosure)
* [Registry](/community/working-groups/registry)
* [SDK](/community/working-groups/sdk)
* [Server Card](/community/working-groups/server-card)
* [Skills Over MCP](/community/working-groups/skills-over-mcp)
* [Tasks and Events](/community/working-groups/tasks-events)
* [Transports](/community/working-groups/transports)

Interest groups:

* [Agents](/community/interest-groups/agents)
* [Authorization](/community/interest-groups/auth)
* [Enterprise](/community/interest-groups/enterprise)
* [Financial Services](/community/interest-groups/financial-services)
* [Scientific Computing](/community/interest-groups/scientific-computing)
* [Security](/community/interest-groups/security)
* [Tool Annotations](/community/interest-groups/tool-annotations)

## Joining a group

Join the group's Discord channel, which the charter names ([Communication](/community/communication#discord) gives the naming convention). Attend the group's call, listed on [meet.modelcontextprotocol.io](https://meet.modelcontextprotocol.io), and follow its agenda and notes thread (see [Meetings and channels](#meetings-and-channels)). Offering to take notes, prepare an agenda or facilitate a call is the fastest way in. Share your use cases in SEP discussions and take on working group deliverables when you are ready.

To be listed as a Participant, ask a Lead. Working group (WG) Member status follows the nomination process under [Participation levels](#participation-levels). Member lists live in the [access repository](https://github.com/modelcontextprotocol/access), which drives GitHub team membership and Discord roles. The [Antitrust Policy](/community/antitrust) applies in every group meeting.

## Leadership

Each group has one or more Leads, called Facilitators in an interest group. A Lead or Facilitator must hold at least [Member](/community/contributor-ladder#member) status and show sustained engagement with the group's scope. They must be able to facilitate across organizations, represent several perspectives fairly, and commit to running the group's operations; for a WG Lead that means 2 to 3 hours a week. The group and its leadership must be sponsored by at least two Core Maintainers or one Lead Maintainer.

Every Lead and Facilitator must:

* schedule and run regular meetings under [Meetings and channels](#meetings-and-channels)
* set agendas with participants and publish them in advance
* make sure meeting notes are published
* keep the charter and other group documentation current
* keep the member list and access list in the [access repository](https://github.com/modelcontextprotocol/access) current
* recruit and retain a broad membership across organizations and perspectives

A WG Lead must also:

* drive the group's proposals through the [SEP process](/community/sep-guidelines) to resolution
* triage SEPs in the group's scope and close those that do not fit the roadmap, giving written rationale on the pull request; the author may appeal to Core Maintainers
* escalate blocked decisions to Core Maintainers with clear context
* keep the group's roadmap (the charter's Active Work Items) current and feed it into the [project roadmap](/development/roadmap)
* regularly check the group's general direction with one or more Core Maintainers
* post the quarterly update under [Reporting](#reporting)

Leading a group does not require Maintainer status, and it counts toward advancement to [Maintainer](/community/contributor-ladder#maintainer). A Lead or Facilitator who is not a Maintainer works with one for merge decisions. Lead authority covers group operations, not specification approval. A WG Lead may [sponsor SEPs](/community/sep-guidelines#sponsors) within the group's scope.

## Participation levels

| Level | Description | Privileges |
| - | - | - |
| Observer | Anyone interested in following the group's work | Read access, may attend meetings, limited discussion participation |
| Participant | Active contributor to group discussions | Can propose agenda items, participate in async votes |
| WG Member | Sustained contributor with demonstrated expertise | Counted for quorum (WGs only) |
| Lead/Facilitator | Operational leadership of the group | Sets agenda, facilitates, escalates |

WG Member is a group-level tier distinct from the project-wide [Member](/community/contributor-ladder#member) role: a person may be a WG Member without holding Member status, and vice versa. Interest groups primarily operate with Observers, Participants and Facilitators, and may adopt the WG Member tier if their work warrants formal decision-making.

In a working group, or an interest group that has adopted the tier, becoming a WG Member requires three things:

* sustained participation over 3 months with contributions of code, specification text, reviews or documentation
* nomination by an existing WG Member or Lead
* no objection from the Leads, Core Maintainers or Lead Maintainers within 7 days

WG Members keep their name, organization and Discord handle current in the group's member list. A WG Member who does not participate for 3 consecutive months is moved to emeritus status and may return by demonstrating renewed participation.
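
The nomination and emeritus rules can be read as two small checks. This is a minimal sketch, not project tooling: `Nomination`, its fields, both functions and the status strings are hypothetical.

```python
from dataclasses import dataclass

REQUIRED_MONTHS = 3


@dataclass(frozen=True)
class Nomination:
    """Hypothetical record of one WG Member nomination."""

    months_participating: int
    nominator_role: str
    # True if a Lead, Core Maintainer or Lead Maintainer objected within the 7 days.
    objected: bool = False


def nomination_status(nomination: Nomination, window_closed: bool) -> str:
    """Hypothetical helper: report where a nomination stands."""
    if nomination.months_participating < REQUIRED_MONTHS:
        return "ineligible"
    if nomination.nominator_role not in {"WG Member", "Lead"}:
        return "ineligible"
    if nomination.objected:
        return "objected"
    return "accepted" if window_closed else "pending"


def moves_to_emeritus(active_by_month: list[bool]) -> bool:
    """Hypothetical helper: True if the 3 most recent months show no participation."""
    # One flag per month, most recent month last.
    recent = active_by_month[-REQUIRED_MONTHS:]
    return len(recent) == REQUIRED_MONTHS and not any(recent)
```

The sketch takes the months of sustained participation, and whether the 7-day objection window has closed, as inputs.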

## Making decisions

Working groups make binding decisions within their scope through three steps, each attempted before the next.

1. Lazy consensus. A proposal is announced with a clear deadline of at least 5 days for minor items and 10 days for significant items. Silence is consent. Any WG Member may block with a documented objection, which must propose alternatives or clear criteria for resolution. If no block is raised by the deadline, the proposal is accepted.
2. Formal vote. A vote is triggered when a WG Member blocks during the lazy consensus period, or when a Lead or three or more WG Members request one. Quorum is 50% of active WG Members. Routine matters pass by simple majority and scope changes by a two-thirds majority. Core Maintainer feedback is advisory unless explicitly stated as binding. Every vote is documented with rationale.
3. Escalation. If the vote fails to resolve the matter (quorum is not met, the proposal does not pass, or the result is contested), the Lead escalates to Core Maintainers under [Escalation](#escalation).
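
The deadlines, vote triggers and thresholds in these steps can be sketched as follows. The function names, parameters and result strings are hypothetical. The rules above do not cover abstentions or how Participants' ballots are weighed, so this sketch leaves abstentions out and takes the number of WG Members voting and the yes and no counts as inputs.

```python
from datetime import date, timedelta


def earliest_deadline(announced: date, significant: bool) -> date:
    """Hypothetical helper: earliest allowed lazy consensus deadline."""
    return announced + timedelta(days=10 if significant else 5)


def needs_vote(blocked: bool, lead_requested: bool, member_requests: int) -> bool:
    """Hypothetical helper: True if a formal vote is triggered."""
    return blocked or lead_requested or member_requests >= 3


def tally(
    active_members: int,
    members_voting: int,
    yes: int,
    no: int,
    scope_change: bool = False,
    contested: bool = False,
) -> str:
    """Hypothetical helper: outcome of a formal vote."""
    # Quorum is 50% of active WG Members; integer arithmetic avoids rounding.
    if 2 * members_voting < active_members:
        return "escalate"
    if scope_change:
        passed = yes > 0 and 3 * yes >= 2 * (yes + no)  # two-thirds majority
    else:
        passed = yes > no  # simple majority
    return "accepted" if passed and not contested else "escalate"
```

A group with 9 active WG Members needs 5 of them for quorum. A 3 to 2 vote passes a routine matter but not a scope change, while a 4 to 2 vote passes both.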

Interest groups operate by rough consensus and their output is non-binding. An interest group that has adopted the WG Member tier may use these steps for internal decisions.

Each working group's charter records, in its Authority and Decision Rights table, the decisions the group takes at each level. That table is approved with the charter and changed under [Amending or retiring a group](#amending-or-retiring-a-group).

## Escalation

The generic escalation procedure and response-time matrix are defined in the [Contributor Ladder](/community/contributor-ladder#escalation).

Technical and design disagreements within a group's scope are resolved in the group before Core Maintainers are involved: a working group uses [Making decisions](#making-decisions), and an interest group's Facilitator seeks rough consensus. The following should be escalated directly to Core Maintainers:

* scope disputes (whether a topic falls within the charter)
* authority disputes (whether the group may decide a matter)
* cross-group conflicts
* Code of Conduct or behavioral concerns
* membership or participation disputes

When a Lead escalates, the Core Maintainer group designates one of its members, who should not share organizational affiliation with the parties involved, to resolve the issue and report back to the group. That Core Maintainer provides binding guidance, requests more information, or recommends that the full Core Maintainer group deliberate. An escalation should receive an initial response within 5 business days.
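
As a rough illustration, the sketch below filters for unaffiliated Core Maintainers and computes the response date. Both helpers and their inputs are hypothetical. It assumes business days run Monday to Friday with no holidays, and that counting starts the day after the escalation is raised.

```python
from datetime import date, timedelta


def unaffiliated(core_maintainers: dict[str, str], party_orgs: set[str]) -> list[str]:
    """Hypothetical helper: Core Maintainers outside the parties' organizations."""
    # core_maintainers maps each name to that person's organization.
    return sorted(name for name, org in core_maintainers.items() if org not in party_orgs)


def respond_by(escalated_on: date, business_days: int = 5) -> date:
    """Hypothetical helper: date by which an initial response is expected."""
    # Assumption: Monday to Friday, no holidays, counting from the next day.
    current = escalated_on
    while business_days > 0:
        current += timedelta(days=1)
        if current.weekday() < 5:  # 0 is Monday, 4 is Friday
            business_days -= 1
    return current
```

Under these assumptions, an escalation raised on a Friday should get an initial response by the following Friday.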

## Meetings and channels

Leads set each group's meeting frequency, format and duration; there is no fixed cadence. Every group meeting must:

* be open to all community participants, with no closed or organization-internal meetings
* be published on [meet.modelcontextprotocol.io](https://meet.modelcontextprotocol.io) at least 7 days in advance
* have a public agenda; the agenda or a link to it should be posted as a [GitHub Discussion in the Meeting Notes category](https://github.com/modelcontextprotocol/modelcontextprotocol/discussions/) before the meeting
* have its notes published to the same discussion within 48 hours
* use the official Google Meet transcription as its only automated record; third-party AI notetakers and meeting bots are not permitted, per the [Code of Conduct](https://github.com/modelcontextprotocol/modelcontextprotocol/blob/main/CODE_OF_CONDUCT.md#community-meetings)
* run under the [Code of Conduct](/community/policies#code-of-conduct) and the [Antitrust Policy](/community/antitrust), whose Conduct of Meetings section requires agendas and minutes
* link [Project Policies](/community/policies) from its agenda
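
The timing requirements in this list can be worked out from a meeting's start and end times. A minimal sketch, with a hypothetical function and key names, assuming the 48-hour window for notes starts when the meeting ends:

```python
from datetime import datetime, timedelta, timezone


def meeting_deadlines(start: datetime, end: datetime) -> dict[str, datetime]:
    """Hypothetical helper: latest times for each publishing step."""
    return {
        # Listed on the meeting calendar at least 7 days in advance.
        "publish_by": start - timedelta(days=7),
        # Agenda, or a link to it, posted before the meeting begins.
        "agenda_before": start,
        # Assumption: the 48 hours are counted from the end of the meeting.
        "notes_by": end + timedelta(hours=48),
    }


# Hypothetical one-hour meeting; timezone-aware values avoid ambiguity.
deadlines = meeting_deadlines(
    start=datetime(2025, 3, 12, 16, 0, tzinfo=timezone.utc),
    end=datetime(2025, 3, 12, 17, 0, tzinfo=timezone.utc),
)
```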

Leads should involve WG Members and Participants in preparing agendas, taking notes and facilitating.

Each group has a Discord channel (named per the convention in [Communication](/community/communication#discord)) for quick questions and coordination; responses there are best effort. Long-form technical discussion goes to [GitHub Discussions](https://github.com/modelcontextprotocol/modelcontextprotocol/discussions/), which are triaged weekly, and a group may have its own Discussions category on request. Leads are granted the roles needed to manage and moderate both.

## Reporting

Each working group posts a quarterly update at the end of January, April, July and October as a document in its GitHub Discussions category, covering progress against deliverables, blocked items and escalations, membership changes, upcoming priorities, and resource needs. Core Maintainers may take it up at their meeting. Interest groups have no reporting requirement but should keep their charter and member list current.
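
A Lead setting a reminder could compute the next due date as in this sketch. The helper is hypothetical, and it assumes "the end of" a month means its last calendar day.

```python
import calendar
from datetime import date

REPORT_MONTHS = (1, 4, 7, 10)  # January, April, July, October


def next_update_due(today: date) -> date:
    """Hypothetical helper: first quarterly due date on or after `today`."""
    # Assumption: each update is due on the last calendar day of its month.
    due_dates = (
        date(year, month, calendar.monthrange(year, month)[1])
        for year in (today.year, today.year + 1)  # next year covers Nov and Dec
        for month in REPORT_MONTHS
    )
    return next(due for due in due_dates if due >= today)
```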

## Forming a group

### Working group

A working group is formed when a widely acknowledged problem needs coordinated work. Prior discussion in an interest group helps but is not required: if you have a clear deliverable, you may propose a working group directly. The group and its Leads need the sponsorship set out under [Leadership](#leadership); ask in the Discord channel closest to the topic or in `#wg-ig-group-creation`. Once sponsored, the proposers submit a charter as described in [Submitting a charter](/community/charter-template#submitting-a-charter). The WG Lead approves the initial member list.

### Interest group

Fill out the creation template in the `#wg-ig-group-creation` channel on [Discord](https://discord.gg/modelcontextprotocol). A Core Maintainer reviews the proposal, and the group and its Facilitators need the sponsorship set out under [Leadership](#leadership). Once sponsored, the Facilitators organize the group and submit a charter the same way a working group does, with the file under `docs/community/interest-groups/`.

## Amending or retiring a group

A change to a group's charter is proposed by a Lead, a Facilitator or a Core Maintainer, approved by Core Maintainers, and recorded in the charter's Changelog.

A working group is retired when its Lead or a Core Maintainer proposes retirement with rationale and a Core Maintainer or Lead Maintainer approves. It is also retired when it has completed all planned deliverables or has had no active work for a sustained period. Core Maintainers or Lead Maintainers may retire an interest group that is no longer active or needed.

When a working group or interest group is retired, its documentation is archived and its channels are marked inactive.